---
name: mcp-builder
description: Guide for creating high-quality MCP (Model Context Protocol) servers that enable LLMs to interact with external services through well-designed tools. Use when building MCP servers to integrate external APIs or services, whether in Python (FastMCP) or Node/TypeScript (MCP SDK).
license: Complete terms in LICENSE.txt
---

# MCP Server Development Guide

## Overview

Create MCP (Model Context Protocol) servers that enable LLMs to interact with external services through well-designed tools. The quality of an MCP server is measured by how well it enables LLMs to accomplish real-world tasks.

---

# Process

## 🚀 High-Level Workflow

Creating a high-quality MCP server involves four main phases:

### Phase 1: Deep Research and Planning

#### 1.1 Understand Modern MCP Design

**API Coverage vs. Workflow Tools:**
Balance comprehensive API endpoint coverage with specialized workflow tools. Workflow tools can be more convenient for specific tasks, while comprehensive coverage gives agents the flexibility to compose operations. Performance varies by client: some clients benefit from code execution that combines basic tools, while others work better with higher-level workflows. When uncertain, prioritize comprehensive API coverage.

**Tool Naming and Discoverability:**
Clear, descriptive tool names help agents find the right tools quickly. Use consistent prefixes (e.g., `github_create_issue`, `github_list_repos`) and action-oriented naming.
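
A minimal sketch of a naming check, assuming a `<prefix>_<verb>_<noun>` pattern with a single-word prefix. `checkToolName` and the verb list are hypothetical, not part of MCP or any SDK.

```typescript
// Hypothetical verb allowlist; extend it to fit the API you are wrapping.
const ACTION_VERBS = ["create", "delete", "get", "list", "search", "update"];

/** Hypothetical helper: lists how `toolName` departs from `<prefix>_<verb>_<noun>`. */
function checkToolName(toolName: string, prefix: string): string[] {
  const problems: string[] = [];
  if (!/^[a-z][a-z0-9]*(_[a-z0-9]+)*$/.test(toolName)) {
    problems.push("use lowercase snake_case");
  }
  const [first, verb = "", ...noun] = toolName.split("_");
  if (first !== prefix) problems.push(`start with "${prefix}_"`);
  if (!ACTION_VERBS.includes(verb)) problems.push("follow the prefix with an action verb");
  if (noun.length === 0) problems.push("end with the resource the tool acts on");
  return problems;
}
```

`checkToolName("github_create_issue", "github")` reports no problems, while a bare `issues` fails the prefix, verb, and resource checks.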

**Context Management:**
Agents benefit from concise tool descriptions and the ability to filter and paginate results, because every token a tool returns consumes the agent's context. Design tools that return focused, relevant data. Some clients support code execution, which can help agents filter and process data efficiently.
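
One way to keep results focused is to filter on the server, cap the count, and drop bulky fields. The `Issue` shape and `summarizeIssues` below are assumptions for illustration.

```typescript
// Hypothetical upstream record; `body` stands in for any large field.
interface Issue {
  number: number;
  title: string;
  state: "open" | "closed";
  body: string;
}

type IssueSummary = Pick<Issue, "number" | "title">;

/** Hypothetical helper: filters by state, keeps at most `limit` items, and omits `body`. */
function summarizeIssues(
  issues: Issue[],
  state: Issue["state"],
  limit: number,
): { items: IssueSummary[]; total: number } {
  const matching = issues.filter((issue) => issue.state === state);
  return {
    items: matching.slice(0, limit).map(({ number, title }) => ({ number, title })),
    // `total` counts every match, so the agent can tell when results were cut off.
    total: matching.length,
  };
}
```

The agent can then fetch full details for only the issues it needs through a separate tool.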

**Actionable Error Messages:**
Error messages should state what failed and give the agent a specific next step, such as which argument to fix or which tool to call instead.
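
A minimal sketch that maps upstream HTTP statuses to next steps. The `content` and `isError` fields follow the MCP tool result shape; `httpErrorResult`, the `GITHUB_TOKEN` variable name, and the message wording are assumptions.

```typescript
// Subset of the MCP tool result shape.
interface ToolResult {
  content: { type: "text"; text: string }[];
  isError?: boolean;
}

// Hypothetical wording and environment variable name.
const NEXT_STEPS: Record<number, string> = {
  401: "Check that the GITHUB_TOKEN environment variable holds a valid token.",
  403: "The token lacks permission for this resource. Ask the user to grant access.",
  404: "Call github_list_repos to find valid repository names.",
  429: "Rate limit reached. Wait before retrying, or request fewer items.",
};

/** Hypothetical helper: reports the failure plus a concrete next step. */
function httpErrorResult(httpStatus: number, resource: string): ToolResult {
  const nextStep = NEXT_STEPS[httpStatus] ?? "Retry once, then report the error to the user.";
  return {
    isError: true,
    content: [
      { type: "text", text: `Request for ${resource} failed (HTTP ${httpStatus}). ${nextStep}` },
    ],
  };
}
```

Returning the failure as a tool result with `isError: true` lets the model read the message and correct its next call.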

#### 1.2 Study MCP Protocol Documentation

**Navigate the MCP specification:**

Start with the sitemap to find relevant pages: `https://modelcontextprotocol.io/sitemap.xml`

Then fetch specific pages in Markdown by appending `.md` to the URL (e.g., `https://modelcontextprotocol.io/specification/draft.md`).
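
These two steps can be sketched as follows, assuming the sitemap lists each page in a standard `<loc>` element. `markdownUrls` is a hypothetical helper that takes the already fetched sitemap text.

```typescript
/** Hypothetical helper: picks sitemap URLs containing `keyword` and appends `.md`. */
function markdownUrls(sitemapXml: string, keyword: string): string[] {
  // Assumption: each URL is plain text inside a <loc> element.
  const locs: string[] = sitemapXml.match(/<loc>[^<]+<\/loc>/g) ?? [];
  return locs
    .map((loc) => loc.slice("<loc>".length, -"</loc>".length).trim())
    .filter((url) => url.includes(keyword))
    // Drop a trailing slash so the suffix attaches to the page name.
    .map((url) => `${url.replace(/\/$/, "")}.md`);
}
```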

Key pages to review:
- Specification overview and architecture
- Transport mechanisms (streamable HTTP, stdio)
- Tool, resource, and prompt definitions

#### 1.3 Study Framework Documentation

**Recommended stack:**
- **Language**: TypeScript. It has high-quality SDK support and good compatibility with many execution environments (e.g., MCPB). AI models also generate TypeScript well, thanks to its broad usage, static typing, and good linting tools.
- **Transport**: Streamable HTTP with stateless JSON responses for remote servers (simpler to scale and maintain than stateful sessions and streaming responses); stdio for local servers.
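
To illustrate what stateless JSON means, this sketch computes each JSON-RPC response from the request body alone. `handleMessage` and `example_list_items` are hypothetical; initialization, notifications, and request validation are left out because the SDK handles them in a real server.

```typescript
interface RpcRequest {
  jsonrpc: "2.0";
  id: number | string;
  method: string;
}

// Hypothetical tool catalog, fixed at startup and never mutated.
const TOOLS = [
  { name: "example_list_items", description: "List items.", inputSchema: { type: "object" } },
];

/** Hypothetical handler: one JSON request in, one JSON response out, no session lookup. */
function handleMessage(body: string): string {
  let request: RpcRequest;
  try {
    // Assumption: valid JSON has the RpcRequest shape (validation omitted).
    request = JSON.parse(body) as RpcRequest;
  } catch {
    const error = { code: -32700, message: "Parse error" };
    return JSON.stringify({ jsonrpc: "2.0", id: null, error });
  }
  if (request.method === "tools/list") {
    return JSON.stringify({ jsonrpc: "2.0", id: request.id, result: { tools: TOOLS } });
  }
  const error = { code: -32601, message: "Method not found" };
  return JSON.stringify({ jsonrpc: "2.0", id: request.id, error });
}
```

Because nothing carries over between calls, any replica behind a load balancer can answer any request.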

**Load framework documentation:**

- **MCP Best Practices**: [📋 View Best Practices](./reference/mcp_best_practices.md) - Core guidelines

**For TypeScript (recommended):**

The TypeScript SDK has two major versions. Pick one before writing code:
- **v2** (`@modelcontextprotocol/server`): the current stable release. Use it for new servers.
- **v1** (`@modelcontextprotocol/sdk`): receives bug and security fixes only. Use it only when the project's `package.json` already depends on `@modelcontextprotocol/sdk`, or migrate that project with `npx @modelcontextprotocol/codemod@latest v1-to-v2 .`

If the project already uses v1, tell the user once, in a sentence or two, that v2 (`@modelcontextprotocol/server`) is the current stable release, that v1 receives only bug and security fixes, and that `npx @modelcontextprotocol/codemod@latest v1-to-v2 .` migrates the project. Then continue with v1 unless the user asks to migrate.

Don't mix the two in one project: v1 code samples (imports from `@modelcontextprotocol/sdk/...`) don't apply to v2.

- **TypeScript SDK (v2)**: Use WebFetch to load `https://raw.githubusercontent.com/modelcontextprotocol/typescript-sdk/main/README.md`; the full docs index is `https://ts.sdk.modelcontextprotocol.io/v2/llms.txt`
- [⚡ TypeScript Guide (v2)](./reference/node_mcp_server_v2.md) - TypeScript patterns and examples
- For v1 projects only: `https://raw.githubusercontent.com/modelcontextprotocol/typescript-sdk/v1.x/README.md` and the [TypeScript Guide (v1)](./reference/node_mcp_server.md)
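
The version rule can be sketched as a check on a parsed `package.json`. `chooseSdk` is a hypothetical helper, and it assumes only `dependencies` and `devDependencies` matter.

```typescript
interface PackageJson {
  dependencies?: Record<string, string>;
  devDependencies?: Record<string, string>;
}

/** Hypothetical helper: v1 only when already installed, v2 otherwise. */
function chooseSdk(pkg: PackageJson): "v1" | "v2" | "mixed" {
  const deps = { ...pkg.dependencies, ...pkg.devDependencies };
  const hasV1 = "@modelcontextprotocol/sdk" in deps;
  const hasV2 = "@modelcontextprotocol/server" in deps;
  // Both packages present: resolve the conflict before writing code.
  if (hasV1 && hasV2) return "mixed";
  return hasV1 ? "v1" : "v2";
}
```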

**For Python:**
- **Python SDK**: Use WebFetch to load `https://raw.githubusercontent.com/modelcontextprotocol/python-sdk/main/README.md`
- [🐍 Python Guide](./reference/python_mcp_server.md) - Python patterns and examples

#### 1.4 Plan Your Implementation

**Understand the API:**
Review the service's API documentation to identify key endpoints, authentication requirements, and data models. Use web search and WebFetch as needed.

**Tool Selection:**
Prioritize comprehensive API coverage. List endpoints to implement, starting with the most common operations.

---

### Phase 2: Implementation

#### 2.1 Set Up Project Structure

See the language-specific guides for project setup:
- [⚡ TypeScript Guide (v2)](./reference/node_mcp_server_v2.md) - Project structure, package.json, tsconfig.json ([v1](./reference/node_mcp_server.md) for existing v1 projects)
- [🐍 Python Guide](./reference/python_mcp_server.md) - Module organization, dependencies

#### 2.2 Implement Core Infrastructure

Create shared utilities:
- API client with authentication
- Error handling helpers
- Response formatting (JSON/Markdown)
- Pagination support
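
A minimal sketch of the formatting and pagination utilities, assuming offset-based paging over an in-memory list. `paginate` and `formatPage` are the example's own helper names; the `has_more` and `next_offset` fields match the TypeScript guides.

```typescript
// Page shape shared by every list tool.
interface PageResult<T> {
  items: T[];
  total: number;
  has_more: boolean;
  next_offset?: number;
}

/** Slices one page. Assumes `offset >= 0` and `limit >= 1` were validated upstream. */
function paginate<T>(all: T[], offset: number, limit: number): PageResult<T> {
  const items = all.slice(offset, offset + limit);
  const end = offset + items.length;
  return end < all.length
    ? { items, total: all.length, has_more: true, next_offset: end }
    : { items, total: all.length, has_more: false };
}

/** Renders a page as JSON, or as a Markdown list with a hint for the next call. */
function formatPage<T>(
  page: PageResult<T>,
  format: "json" | "markdown",
  toLine: (item: T) => string,
): string {
  if (format === "json") return JSON.stringify(page);
  const lines = page.items.map((item) => `- ${toLine(item)}`);
  if (page.has_more) {
    const shown = `Showing ${page.items.length} of ${page.total}.`;
    lines.push("", `${shown} Call again with offset=${page.next_offset} for more.`);
  }
  return lines.join("\n");
}
```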

#### 2.3 Implement Tools

For each tool:

**Input Schema:**
- Use Zod (TypeScript) or Pydantic (Python)
- Include constraints and clear descriptions
- Add examples in field descriptions
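
Clients receive the input schema as JSON Schema, so a well-specified Zod or Pydantic model should produce something like this sketch. The `github_list_issues` tool, its fields, and its limits are hypothetical.

```typescript
// Input schema for a hypothetical `github_list_issues` tool.
const listIssuesInputSchema = {
  type: "object",
  properties: {
    repo: {
      type: "string",
      pattern: "^[^/]+/[^/]+$", // exactly one slash, with text on both sides
      description: 'Repository as "owner/name", e.g. "octocat/hello-world"',
    },
    state: {
      type: "string",
      enum: ["open", "closed"],
      default: "open",
      description: 'Issue state to return, e.g. "closed"',
    },
    limit: {
      type: "integer",
      minimum: 1,
      maximum: 100, // assumed cap to keep responses small
      default: 20,
      description: "Maximum number of issues to return, e.g. 10",
    },
  },
  required: ["repo"],
  additionalProperties: false,
} as const;
```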

**Output Schema:**
- Define `outputSchema` where possible for structured data
- Use `structuredContent` in tool responses (TypeScript SDK feature)
- Helps clients understand and process tool outputs
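
A minimal sketch pairing an output schema with a matching result. `outputSchema` and `structuredContent` are MCP field names; the issue fields and `issueResult` are assumptions.

```typescript
// Hypothetical output schema for a tool that creates an issue.
const createIssueOutputSchema = {
  type: "object",
  properties: {
    number: { type: "integer", description: "Number of the new issue" },
    url: { type: "string", description: "Web URL of the new issue" },
  },
  required: ["number", "url"],
} as const;

// TypeScript mirror of the schema above.
interface CreatedIssue {
  number: number;
  url: string;
}

/** Hypothetical helper: returns the same data as structured content and as text. */
function issueResult(issue: CreatedIssue) {
  return {
    // Serialized copy for clients that only read text content.
    content: [{ type: "text" as const, text: JSON.stringify(issue) }],
    structuredContent: issue,
  };
}
```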

**Tool Description:**
- Concise summary of functionality
- Parameter descriptions
- Return type schema

**Implementation:**
- Use async/await for I/O operations
- Catch errors and return actionable messages
- Support pagination where applicable
- Return both text content and structured data when using modern SDKs
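
These points can be combined in one handler, sketched here with a hypothetical cursor-based `FetchRepos` client passed in as a parameter. SDK registration is omitted because it differs between versions.

```typescript
// Hypothetical upstream page and client signature.
interface RepoPage {
  repos: string[];
  nextCursor?: string;
}
type FetchRepos = (cursor?: string) => Promise<RepoPage>;

// Subset of the MCP tool result shape.
interface HandlerResult {
  content: { type: "text"; text: string }[];
  structuredContent?: RepoPage;
  isError?: boolean;
}

/** Hypothetical handler: fetches one page and converts failures into tool errors. */
async function listRepos(fetchRepos: FetchRepos, cursor?: string): Promise<HandlerResult> {
  try {
    const page = await fetchRepos(cursor);
    return { content: [{ type: "text", text: JSON.stringify(page) }], structuredContent: page };
  } catch (error) {
    const reason = error instanceof Error ? error.message : String(error);
    const hint = "Retry without a cursor to start from the first page.";
    return {
      isError: true,
      content: [{ type: "text", text: `Could not list repositories: ${reason}. ${hint}` }],
    };
  }
}
```

Passing the client in as a parameter lets you test the handler with a stub instead of the live API.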

**Annotations:**
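- `readOnlyHint`: `true` if the tool does not modify its environment
- `destructiveHint`: `true` if the tool may delete or overwrite data, `false` if it only adds data
- `idempotentHint`: `true` if repeating a call with the same arguments has no additional effect
- `openWorldHint`: `true` if the tool interacts with external entities (e.g., a third-party API or the web)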
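
A sketch of plausible annotations for three tools, plus how a client might read them. In the MCP schema, an omitted `readOnlyHint` defaults to `false` and an omitted `destructiveHint` to `true`. `github_delete_repo` and `mayBeDestructive` are hypothetical.

```typescript
interface ToolAnnotations {
  readOnlyHint?: boolean;
  destructiveHint?: boolean;
  idempotentHint?: boolean;
  openWorldHint?: boolean;
}

const annotationsByTool: Record<string, ToolAnnotations> = {
  github_list_repos: { readOnlyHint: true, openWorldHint: true },
  // Adds data only; calling it twice creates two issues.
  github_create_issue: {
    readOnlyHint: false,
    destructiveHint: false,
    idempotentHint: false,
    openWorldHint: true,
  },
  // Hypothetical tool; a second delete of the same repo changes nothing further.
  github_delete_repo: {
    readOnlyHint: false,
    destructiveHint: true,
    idempotentHint: true,
    openWorldHint: true,
  },
};

/** Hypothetical client-side check that applies the defaults for omitted hints. */
function mayBeDestructive(hints: ToolAnnotations): boolean {
  return !(hints.readOnlyHint ?? false) && (hints.destructiveHint ?? true);
}
```

An unannotated tool is treated as potentially destructive, so set the hints explicitly. They are hints rather than guarantees, so enforce permissions in the server itself.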

---

### Phase 3: Review and Test

#### 3.1 Code Quality

Confirm the server has:
- No duplicated code (DRY principle)
- Consistent error handling
- Full type coverage
- Clear tool descriptions
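
Missing descriptions can be caught mechanically. This sketch assumes you pass in the `tools` array from a `tools/list` response; `findUndocumented` is hypothetical and checks presence only, not clarity.

```typescript
// Subset of a tool definition as returned by `tools/list`.
interface ToolDefinition {
  name: string;
  description?: string;
  inputSchema: { properties?: Record<string, { description?: string }> };
}

/** Hypothetical check: names every tool or parameter with a missing or blank description. */
function findUndocumented(tools: ToolDefinition[]): string[] {
  const missing: string[] = [];
  for (const tool of tools) {
    if (!tool.description?.trim()) missing.push(tool.name);
    for (const [param, schema] of Object.entries(tool.inputSchema.properties ?? {})) {
      if (!schema.description?.trim()) missing.push(`${tool.name}.${param}`);
    }
  }
  return missing;
}
```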

#### 3.2 Build and Test

**TypeScript:**
- Run `npm run build` to verify compilation
- v2 projects: run the self-check script from the [v2 guide](./reference/node_mcp_server_v2.md#verify-your-server) against the built server
- Test with MCP Inspector: `npx @modelcontextprotocol/inspector`

**Python:**
- Verify syntax: `python -m py_compile your_server.py`
- Test with MCP Inspector

See the language-specific guides for detailed testing approaches and quality checklists.

---

### Phase 4: Create Evaluations

After implementing your MCP server, create comprehensive evaluations to test its effectiveness.

**Load [✅ Evaluation Guide](./reference/evaluation.md) for complete evaluation guidelines.**

#### 4.1 Understand Evaluation Purpose

Use evaluations to test whether LLMs can effectively use your MCP server to answer realistic, complex questions.

#### 4.2 Create 10 Evaluation Questions

To create effective evaluations, follow the process outlined in the evaluation guide:

1. **Tool Inspection**: List available tools and understand their capabilities
2. **Content Exploration**: Use READ-ONLY operations to explore available data
3. **Question Generation**: Create 10 complex, realistic questions
4. **Answer Verification**: Solve each question yourself to verify answers

#### 4.3 Evaluation Requirements

Ensure each question is:
- **Independent**: Does not depend on other questions
- **Read-only**: Requires only non-destructive operations
- **Complex**: Requires multiple tool calls and deep exploration
- **Realistic**: Reflects real use cases humans would care about
- **Verifiable**: Has a single, clear answer that can be checked by string comparison
- **Stable**: Has an answer that won't change over time
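
A minimal sketch of string-comparison grading, assuming an exact match after trimming whitespace. `isCorrect` is hypothetical, and the provided evaluation scripts may compare answers differently.

```typescript
/** Hypothetical grader: exact, case-sensitive match after trimming surrounding whitespace. */
function isCorrect(expected: string, actual: string): boolean {
  return expected.trim() === actual.trim();
}
```

Under this rule `ASL-3` does not match an expected `3`, so phrase each question to make the answer format unambiguous.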

#### 4.4 Output Format

Create an XML file with this structure:

```xml
<evaluation>
  <qa_pair>
    <question>Find discussions about AI model launches with animal codenames. One model needed a specific safety designation that uses the format ASL-X. What number X was being determined for the model named after a spotted wild cat?</question>
    <answer>3</answer>
  </qa_pair>
  <!-- More qa_pairs... -->
</evaluation>
```
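
If you generate the file from code, escape `&`, `<`, and `>` so the XML stays well-formed. A minimal sketch, with hypothetical helpers `escapeXml` and `buildEvaluationXml`:

```typescript
interface QaPair {
  question: string;
  answer: string;
}

/** Hypothetical helper for element text; `&` goes first to avoid double-escaping. */
function escapeXml(text: string): string {
  return text.replace(/&/g, "&amp;").replace(/</g, "&lt;").replace(/>/g, "&gt;");
}

/** Hypothetical helper: renders pairs in the evaluation file structure. */
function buildEvaluationXml(pairs: QaPair[]): string {
  const blocks = pairs.map(({ question, answer }) =>
    [
      "  <qa_pair>",
      `    <question>${escapeXml(question)}</question>`,
      `    <answer>${escapeXml(answer)}</answer>`,
      "  </qa_pair>",
    ].join("\n"),
  );
  return ["<evaluation>", ...blocks, "</evaluation>"].join("\n");
}
```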

---

# Reference Files

## 📚 Documentation Library

Load these resources as needed during development:

### Core MCP Documentation (Load First)
- **MCP Protocol**: Start with the sitemap at `https://modelcontextprotocol.io/sitemap.xml`, then fetch specific pages by appending `.md` to the URL
- [📋 MCP Best Practices](./reference/mcp_best_practices.md) - Universal MCP guidelines including:
  - Server and tool naming conventions
  - Response format guidelines (JSON vs Markdown)
  - Pagination best practices
  - Transport selection (streamable HTTP vs stdio)
  - Security and error handling standards

### SDK Documentation (Load During Phase 1/2)
- **Python SDK**: Fetch from `https://raw.githubusercontent.com/modelcontextprotocol/python-sdk/main/README.md`
- **TypeScript SDK (v2)**: Fetch from `https://raw.githubusercontent.com/modelcontextprotocol/typescript-sdk/main/README.md`; full docs index at `https://ts.sdk.modelcontextprotocol.io/v2/llms.txt`
- **TypeScript SDK (v1, existing v1 projects only)**: Fetch from `https://raw.githubusercontent.com/modelcontextprotocol/typescript-sdk/v1.x/README.md`

### Language-Specific Implementation Guides (Load During Phase 2)
- [🐍 Python Implementation Guide](./reference/python_mcp_server.md) - Complete Python/FastMCP guide with:
  - Server initialization patterns
  - Pydantic model examples
  - Tool registration with `@mcp.tool`
  - Complete working examples
  - Quality checklist

- [⚡ TypeScript Implementation Guide (SDK v2)](./reference/node_mcp_server_v2.md) - Complete TypeScript guide for `@modelcontextprotocol/server` with:
  - Project setup and the server factory
  - Tool design: Zod 4 schemas, output formats, pagination, errors
  - A complete example serving stdio and Streamable HTTP, plus bearer auth
  - Resources, prompts, and notifications
  - A self-check script to verify the built server
  - Links to SDK examples for advanced features
  - A v1 → v2 translation table, migration steps, and a quality checklist

- [⚡ TypeScript Implementation Guide (SDK v1)](./reference/node_mcp_server.md) - The equivalent guide for existing `@modelcontextprotocol/sdk` projects

### Evaluation Guide (Load During Phase 4)
- [✅ Evaluation Guide](./reference/evaluation.md) - Complete evaluation creation guide with:
  - Question creation guidelines
  - Answer verification strategies
  - XML format specifications
  - Example questions and answers
  - Running an evaluation with the provided scripts
