# MCP Server Evaluation Guide

## Overview

This document provides guidance on creating comprehensive evaluations for MCP servers. Evaluations test whether LLMs can effectively use your MCP server to answer realistic, complex questions using only the tools provided.

---

## Quick Reference

### Evaluation Requirements
- Create 10 human-readable questions
- Questions must be READ-ONLY, INDEPENDENT, NON-DESTRUCTIVE
- Each question requires multiple tool calls (potentially dozens)
- Answers must be single, verifiable values
- Answers must be STABLE (won't change over time)

### Output Format
```xml
<evaluation>
   <qa_pair>
      <question>Your question here</question>
      <answer>Single verifiable answer</answer>
   </qa_pair>
</evaluation>
```

---

## Purpose of Evaluations

The quality of an MCP server is NOT measured by how well or how comprehensively it implements tools. It is measured by how well those implementations (input/output schemas, docstrings/descriptions, functionality) enable an LLM with no other context, and access ONLY to the MCP server, to answer realistic and difficult questions.

## Evaluation Overview

Create 10 human-readable questions that are INDEPENDENT of one another and can be answered using ONLY READ-ONLY, NON-DESTRUCTIVE, and IDEMPOTENT operations. Each question should be:
- Realistic
- Clear and concise
- Unambiguous about what counts as the correct answer
- Complex, requiring potentially dozens of tool calls or steps
- Answerable with a single, verifiable value that you identify in advance

## Question Guidelines

### Core Requirements

1. **Questions MUST be independent**
   - No question should depend on the answer to any other question
   - No question should assume write operations performed while answering another question

2. **Questions MUST require ONLY NON-DESTRUCTIVE AND IDEMPOTENT tool use**
   - Should not instruct or require modifying state to arrive at the correct answer

3. **Questions must be REALISTIC, CLEAR, CONCISE, and COMPLEX**
   - Must require another LLM to use multiple (potentially dozens of) tools or steps to answer

### Complexity and Depth

4. **Questions must require deep exploration**
   - Consider multi-hop questions requiring multiple sub-questions and sequential tool calls
   - Each step should build on information found in previous steps

5. **Questions may require extensive paging**
   - May need paging through multiple pages of results
   - May require querying old data (1-2 years old) to find niche information
   - The questions must be DIFFICULT

6. **Questions must require deep understanding**
   - Surface-level knowledge should not be enough to answer them
   - May pose complex ideas as True/False questions requiring evidence
   - May use a multiple-choice format in which the LLM must investigate each hypothesis

7. **Questions must not be solvable with straightforward keyword search**
   - Do not include specific keywords from the target content
   - Use synonyms, related concepts, or paraphrases
   - Require multiple searches, analyzing multiple related items, extracting context, then deriving the answer
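A rough way to catch keyword leakage is to compare the words in a draft question against the content it targets. The following is a minimal sketch, assuming a tiny illustrative stopword list and hypothetical helper names (`keywords`, `leaked_keywords`); it only detects exact word matches.

```python
import re

# Assumption: a deliberately small stopword list, for illustration only.
STOPWORDS = {"a", "an", "and", "for", "in", "of", "the", "to", "with"}


def keywords(text: str) -> set[str]:
    """Return lowercase word tokens with stopwords removed."""
    return set(re.findall(r"[a-z0-9]+", text.lower())) - STOPWORDS


def leaked_keywords(question: str, target_text: str) -> set[str]:
    """Return words from the target content that appear verbatim in the question."""
    return keywords(question) & keywords(target_text)


title = "Add authentication feature"
leaky = 'Find the pull request titled "Add authentication feature". Who created it?'
paraphrased = "Which user opened the change that introduced sign-in support?"

print(sorted(leaked_keywords(leaky, title)))  # ['add', 'authentication', 'feature']
print(sorted(leaked_keywords(paraphrased, title)))  # []
```

An empty result does not prove the question is hard; it only suggests that a single exact-match search will not find the target.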

### Tool Testing

8. **Questions should stress-test tool return values**
   - May cause tools to return large JSON objects or lists that can overwhelm the LLM's context
   - Should require understanding multiple modalities of data:
     - IDs and names
     - Timestamps and datetimes (months, days, years, seconds)
     - File IDs, names, extensions, and mimetypes
     - URLs, GIDs, etc.
   - Should probe the tool's ability to return all useful forms of data

9. **Questions should MOSTLY reflect real human use cases**
   - The kinds of information retrieval tasks that HUMANS assisted by an LLM would care about

10. **Questions may require dozens of tool calls**
    - This challenges LLMs with limited context
    - It rewards MCP server tools that return only the information that is needed

11. **Include questions with an ambiguous path to the answer**
    - The wording may be open to misreading, OR the question may require difficult decisions about which tools to call
    - Give the LLM room to make mistakes or misinterpret the task
    - Ensure that despite the AMBIGUITY, there is STILL A SINGLE VERIFIABLE ANSWER

### Stability

12. **Questions must be designed so the answer DOES NOT CHANGE**
    - Do not ask questions that rely on "current state", because it changes over time
    - For example, do not count:
      - Number of reactions to a post
      - Number of replies to a thread
      - Number of members in a channel

13. **DO NOT let the MCP server RESTRICT the kinds of questions you create**
    - Create challenging and complex questions
    - Some may not be solvable with the available MCP server tools; such failures point to gaps in the tool set
    - Questions may require specific output formats (datetime vs. epoch time, JSON vs. MARKDOWN)
    - Questions may require dozens of tool calls to complete
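Guideline 12 can be partly checked with a lint pass over the question text. This is a heuristic sketch; the phrase list and the `stability_warnings` helper are assumptions for illustration, and a clean result still needs human review.

```python
import re

# Assumption: phrases that often signal an answer tied to current state.
DYNAMIC_PATTERNS = [
    r"\bcurrent(ly)?\b",
    r"\b(right now|today|latest|so far)\b",
    r"\b(number of|how many) (reactions|replies|members)\b",
]


def stability_warnings(question: str) -> list[str]:
    """Return the first match for each pattern found in the question."""
    found = []
    for pattern in DYNAMIC_PATTERNS:
        match = re.search(pattern, question, flags=re.IGNORECASE)
        if match:
            found.append(match.group(0).lower())
    return found


print(stability_warnings("How many open issues are currently assigned?"))  # ['currently']
print(stability_warnings("How many replies does the thread have?"))  # ['how many replies']
print(stability_warnings("Which user closed the most bugs in March 2024?"))  # []
```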

## Answer Guidelines

### Verification

1. **Answers must be VERIFIABLE via direct string comparison**
   - If the answer can be written in more than one format, clearly specify the output format in the QUESTION
   - Examples: "Use YYYY/MM/DD.", "Respond True or False.", "Answer A, B, C, or D and nothing else."
   - Each answer should be a single VERIFIABLE value such as:
     - User ID, user name, display name, first name, last name
     - Channel ID, channel name
     - Message ID, string
     - URL, title
     - Numerical quantity
     - Timestamp, datetime
     - Boolean (for True/False questions)
     - Email address, phone number
     - File ID, file name, file extension
     - Multiple choice answer
   - Answers must not require special formatting or complex, structured output
   - Answer will be verified using DIRECT STRING COMPARISON
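The sketch below shows why the format instruction matters under direct string comparison: three responses name the same date, but only one matches. `is_correct` is a hypothetical helper rather than the harness's own code.

```python
from datetime import date


def is_correct(expected: str, actual: str) -> bool:
    """Compare answers as plain strings."""
    return expected == actual


# The question says "Use YYYY/MM/DD.", so the expected answer uses that format.
expected = date(2024, 3, 5).strftime("%Y/%m/%d")
responses = ["2024/03/05", "2024-03-05", "March 5, 2024"]

print([is_correct(expected, response) for response in responses])  # [True, False, False]
```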

### Readability

2. **Answers should generally use HUMAN-READABLE formats**
   - Examples: names, first name, last name, datetime, file name, message string, URL, yes/no, true/false, a/b/c/d
   - Prefer these over opaque IDs (though IDs are acceptable)
   - The VAST MAJORITY of answers should be human-readable

### Stability

3. **Answers must be STABLE/STATIONARY**
   - Look at old content (e.g., conversations that have ended, projects that have launched, questions answered)
   - Create QUESTIONS based on "closed" concepts that will always return the same answer
   - Questions may specify a fixed time window so that later activity cannot change the answer
   - Rely on context UNLIKELY to change
   - Example: when asking for a paper's name, be SPECIFIC enough that the answer cannot be confused with papers published later

4. **Answers must be CLEAR and UNAMBIGUOUS**
   - Questions must be designed so there is a single, clear answer
   - The answer should be derivable using the MCP server tools
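Both properties can be checked when computing a candidate answer: a closed time window keeps the result stable, and rejecting ties keeps it unambiguous. This is a minimal sketch; the field names (`closed_by`, `closed_at`), the `top_closer` helper, and the sample records are hypothetical.

```python
from collections import Counter
from datetime import date


def top_closer(issues: list[dict], start: date, end: date) -> str:
    """Return the user who closed the most issues in [start, end), or raise on a tie."""
    counts = Counter(
        issue["closed_by"]
        for issue in issues
        if issue["closed_at"] is not None and start <= issue["closed_at"] < end
    )
    ranked = counts.most_common(2)
    if not ranked:
        raise ValueError("no issues closed in the window")
    if len(ranked) == 2 and ranked[0][1] == ranked[1][1]:
        raise ValueError("tie: the question has no single answer")
    return ranked[0][0]


# Hypothetical records; the April and open issues fall outside the window.
issues = [
    {"closed_by": "sarah_dev", "closed_at": date(2024, 3, 4)},
    {"closed_by": "sarah_dev", "closed_at": date(2024, 3, 20)},
    {"closed_by": "alex_eng", "closed_at": date(2024, 3, 11)},
    {"closed_by": "alex_eng", "closed_at": date(2024, 4, 2)},
    {"closed_by": None, "closed_at": None},
]

print(top_closer(issues, date(2024, 3, 1), date(2024, 4, 1)))  # sarah_dev
```

Widening the window to include April produces a tie, which signals that the question would need to be reworded.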

### Diversity

5. **Answers must be DIVERSE**
   - Each answer is a single VERIFIABLE value, but the set of answers should span diverse modalities and formats
   - User concept: user ID, user name, display name, first name, last name, email address, phone number
   - Channel concept: channel ID, channel name, channel topic
   - Message concept: message ID, message string, timestamp, month, day, year

6. **Answers must NOT be complex structures**
   - Not a list of values
   - Not a complex object
   - Not a list of IDs or strings
   - Not natural language text
   - EXCEPTION: such an answer is acceptable if it can be straightforwardly verified using DIRECT STRING COMPARISON and realistically reproduced
   - In that case, it should be unlikely that an LLM would return the same list in any other order or format
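A simple shape check can flag answers that look like lists, objects, or free text before they reach the evaluation file. The thresholds (two commas, six words) and the `shape_problems` helper are assumptions for illustration, so treat a flag as a prompt to review rather than a rejection.

```python
import json


def shape_problems(answer: str, max_words: int = 6) -> list[str]:
    """Return reasons the answer may be hard to verify by string comparison."""
    problems = []
    try:
        parsed = json.loads(answer)
    except json.JSONDecodeError:
        parsed = None  # Not JSON, which is the common case for plain answers.
    if isinstance(parsed, (list, dict)):
        problems.append("JSON structure")
    # Assumption: line breaks or two or more commas suggest a list.
    if "\n" in answer.strip() or answer.count(",") >= 2:
        problems.append("possible list")
    # Assumption: more than max_words words suggests natural language text.
    if len(answer.split()) > max_words:
        problems.append("possible free text")
    return problems


print(shape_problems("Website Redesign"))  # []
print(shape_problems("repo1, repo2, repo3"))  # ['possible list']
print(shape_problems('{"user": "sarah_dev"}'))  # ['JSON structure']
```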

## Evaluation Process

### Step 1: Documentation Inspection

Read the documentation of the target API:
- Identify the available endpoints and functionality
- If anything is ambiguous, fetch additional information from the web
- Parallelize this step AS MUCH AS POSSIBLE
- Ensure each subagent is ONLY examining documentation from the file system or on the web

### Step 2: Tool Inspection

List the tools available in the MCP server:
- Inspect the MCP server directly
- Understand input/output schemas, docstrings, and descriptions
- Do NOT call the tools themselves at this stage
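Tool listings can be summarized without calling anything. The sketch below works on plain dictionaries shaped like entries in an MCP `tools/list` result (`name`, `inputSchema`, optional `annotations`); the two sample tools and both helper functions are hypothetical.

```python
def describe_tool(tool: dict) -> str:
    """Render a one-line signature, marking optional parameters with '?'."""
    schema = tool.get("inputSchema", {})
    required = set(schema.get("required", []))
    params = [
        name if name in required else f"{name}?"
        for name in schema.get("properties", {})
    ]
    return f"{tool['name']}({', '.join(params)})"


def read_only_candidates(tools: list[dict]) -> list[str]:
    """Keep only tools that explicitly declare readOnlyHint as true."""
    return [
        tool["name"]
        for tool in tools
        if tool.get("annotations", {}).get("readOnlyHint") is True
    ]


# Hypothetical tool entries, for illustration only.
tools = [
    {
        "name": "list_issues",
        "inputSchema": {
            "type": "object",
            "properties": {"repo": {"type": "string"}, "limit": {"type": "integer"}},
            "required": ["repo"],
        },
        "annotations": {"readOnlyHint": True},
    },
    {
        "name": "close_issue",
        "inputSchema": {
            "type": "object",
            "properties": {"issue_id": {"type": "string"}},
            "required": ["issue_id"],
        },
    },
]

print([describe_tool(tool) for tool in tools])
# ['list_issues(repo, limit?)', 'close_issue(issue_id)']
print(read_only_candidates(tools))  # ['list_issues']
```

Annotations are hints supplied by the server, so confirm read-only behavior against the tool description and the API documentation.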

### Step 3: Developing Understanding

Repeat steps 1 & 2 until you have a good understanding:
- Iterate multiple times
- Think about the kinds of tasks you want to create
- Refine your understanding
- At NO stage should you READ the code of the MCP server implementation itself
- Use your intuition and understanding to create reasonable, realistic, but VERY challenging tasks

### Step 4: Read-Only Content Inspection

After understanding the API and tools, USE the MCP server tools:
- Inspect content using READ-ONLY and NON-DESTRUCTIVE operations ONLY
- Goal: identify specific content (e.g., users, channels, messages, projects, tasks) for creating realistic questions
- Do NOT call any tools that modify state
- Do NOT read the code of the MCP server implementation itself
- Parallelize this step with individual sub-agents pursuing independent explorations
- Ensure each subagent is only performing READ-ONLY, NON-DESTRUCTIVE, and IDEMPOTENT operations
- BE CAREFUL: SOME TOOLS may return LOTS OF DATA which would cause you to run out of CONTEXT
- Make INCREMENTAL, SMALL, AND TARGETED tool calls for exploration
- In all tool call requests, use the `limit` parameter to limit results (<10)
- Use pagination
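The exploration rules above can be sketched as a loop with a small page size and a hard cap on pages. The `cursor`, `items`, and `next_cursor` names, the `explore` helper, and the fake tool are assumptions; real tools may paginate differently.

```python
from collections.abc import Callable, Iterator


def explore(
    call_tool: Callable[..., dict], limit: int = 5, max_pages: int = 3
) -> Iterator[dict]:
    """Yield items page by page, stopping at the last page or after max_pages."""
    cursor = None
    for _ in range(max_pages):
        page = call_tool(limit=limit, cursor=cursor)
        yield from page["items"]
        cursor = page.get("next_cursor")
        if cursor is None:
            return


# Hypothetical read-only tool backed by 23 in-memory records.
RECORDS = [{"id": n} for n in range(23)]


def fake_list_issues(limit: int, cursor) -> dict:
    start = int(cursor or 0)
    end = start + limit
    next_cursor = str(end) if end < len(RECORDS) else None
    return {"items": RECORDS[start:end], "next_cursor": next_cursor}


sample = list(explore(fake_list_issues))
print(len(sample))  # 15
```

The page cap bounds how much data enters the context even when the underlying collection is large.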

### Step 5: Task Generation

After inspecting the content, create 10 human-readable questions:
- An LLM should be able to answer these with the MCP server
- Follow all question and answer guidelines above

## Output Format

Each QA pair consists of a question and an answer. The output should be an XML file with this structure:

```xml
<evaluation>
   <qa_pair>
      <question>Find the project created in Q2 2024 with the highest number of completed tasks. What is the project name?</question>
      <answer>Website Redesign</answer>
   </qa_pair>
   <qa_pair>
      <question>Search for issues labeled as "bug" that were closed in March 2024. Which user closed the most issues? Provide their username.</question>
      <answer>sarah_dev</answer>
   </qa_pair>
   <qa_pair>
      <question>Look for pull requests that modified files in the /api directory and were merged between January 1 and January 31, 2024. How many different contributors worked on these PRs?</question>
      <answer>7</answer>
   </qa_pair>
   <qa_pair>
      <question>Find the repository with the most stars that was created before 2023. What is the repository name?</question>
      <answer>data-pipeline</answer>
   </qa_pair>
</evaluation>
```
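Questions that contain `&` or `<` produce invalid XML if pasted in by hand. One way to avoid that, sketched below with the standard library (Python 3.9+ for `ET.indent`), is to generate the file; the `build_evaluation` helper and the sample pair are hypothetical.

```python
import xml.etree.ElementTree as ET


def build_evaluation(pairs: list[tuple[str, str]]) -> str:
    """Serialize (question, answer) pairs; ElementTree escapes special characters."""
    root = ET.Element("evaluation")
    for question, answer in pairs:
        pair = ET.SubElement(root, "qa_pair")
        ET.SubElement(pair, "question").text = question
        ET.SubElement(pair, "answer").text = answer
    ET.indent(root, space="   ")  # Three spaces, matching the layout in this guide.
    return ET.tostring(root, encoding="unicode")


# Hypothetical pair containing an ampersand that must be escaped.
xml_text = build_evaluation(
    [("Who led the R&D project completed in Q2 2024? Provide their username.", "sarah_dev")]
)
print(xml_text)
```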

## Evaluation Examples

### Good Questions

**Example 1: Multi-hop question requiring deep exploration (GitHub MCP)**
```xml
<qa_pair>
   <question>Find the repository that was archived in Q3 2023 and had previously been the most forked project in the organization. What was the primary programming language used in that repository?</question>
   <answer>Python</answer>
</qa_pair>
```

This question is good because:
- Requires multiple searches to find archived repositories
- Needs to identify which had the most forks before archival
- Requires examining repository details for the language
- Answer is a simple, verifiable value
- Based on historical (closed) data that won't change

**Example 2: Requires understanding context without keyword matching (Project Management MCP)**
```xml
<qa_pair>
   <question>Locate the initiative focused on improving customer onboarding that was completed in late 2023. The project lead created a retrospective document after completion. What was the lead's role title at that time?</question>
   <answer>Product Manager</answer>
</qa_pair>
```

This question is good because:
- Doesn't use the specific project name ("initiative focused on improving customer onboarding")
- Requires finding completed projects from a specific timeframe
- Needs to identify the project lead and their role
- Requires understanding context from retrospective documents
- Answer is human-readable and stable
- Based on completed work (won't change)

**Example 3: Complex aggregation requiring multiple steps (Issue Tracker MCP)**
```xml
<qa_pair>
   <question>Among all bugs reported in January 2024 that were marked as critical priority, which assignee resolved the highest percentage of their assigned bugs within 48 hours? Provide the assignee's username.</question>
   <answer>alex_eng</answer>
</qa_pair>
```

This question is good because:
- Requires filtering bugs by date, priority, and status
- Needs to group by assignee and calculate resolution rates
- Requires understanding timestamps to determine 48-hour windows
- Tests pagination (potentially many bugs to process)
- Answer is a single username
- Based on historical data from a specific time period
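The filter, group, and compare steps behind this answer might look like the sketch below. The field names, sample bugs, and `fastest_resolver` helper are hypothetical, and measuring the 48 hours from the report time is an assumption, since the question does not name a starting point.

```python
from collections import defaultdict
from datetime import datetime, timedelta


def fastest_resolver(bugs: list[dict]) -> str:
    """Return the assignee with the highest share of bugs resolved within 48 hours."""
    totals: defaultdict[str, int] = defaultdict(int)
    fast: defaultdict[str, int] = defaultdict(int)
    for bug in bugs:
        reported = bug["reported_at"]
        # Keep only critical bugs reported in January 2024.
        if bug["priority"] != "critical" or (reported.year, reported.month) != (2024, 1):
            continue
        totals[bug["assignee"]] += 1
        resolved = bug["resolved_at"]
        # Assumption: the 48-hour window starts at the report time.
        if resolved is not None and resolved - reported <= timedelta(hours=48):
            fast[bug["assignee"]] += 1
    return max(totals, key=lambda name: fast[name] / totals[name])


def make_bug(assignee: str, priority: str, day: int, hours_to_fix: int) -> dict:
    """Build a hypothetical bug record reported in January 2024."""
    reported = datetime(2024, 1, day)
    return {
        "assignee": assignee,
        "priority": priority,
        "reported_at": reported,
        "resolved_at": reported + timedelta(hours=hours_to_fix),
    }


bugs = [
    make_bug("alex_eng", "critical", 3, 10),
    make_bug("alex_eng", "critical", 9, 47),
    make_bug("sarah_dev", "critical", 5, 12),
    make_bug("sarah_dev", "critical", 15, 72),
    make_bug("alex_eng", "low", 20, 200),  # Ignored: not critical.
]

print(fastest_resolver(bugs))  # alex_eng
```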

**Example 4: Requires synthesis across multiple data types (CRM MCP)**
```xml
<qa_pair>
   <question>Find the account that upgraded from the Starter to Enterprise plan in Q4 2023 and had the highest annual contract value. What industry does this account operate in?</question>
   <answer>Healthcare</answer>
</qa_pair>
```

This question is good because:
- Requires understanding subscription tier changes
- Needs to identify upgrade events in a specific timeframe
- Requires comparing contract values
- Must access account industry information
- Answer is simple and verifiable
- Based on completed historical transactions

### Poor Questions

**Example 1: Answer changes over time**
```xml
<qa_pair>
   <question>How many open issues are currently assigned to the engineering team?</question>
   <answer>47</answer>
</qa_pair>
```

This question is poor because:
- The answer will change as issues are created, closed, or reassigned
- Not based on stable/stationary data
- Relies on "current state", which is dynamic

**Example 2: Too easy with keyword search**
```xml
<qa_pair>
   <question>Find the pull request with title "Add authentication feature" and tell me who created it.</question>
   <answer>developer123</answer>
</qa_pair>
```

This question is poor because:
- Can be solved with a straightforward keyword search for the exact title
- Doesn't require deep exploration or understanding
- No synthesis or analysis needed

**Example 3: Ambiguous answer format**
```xml
<qa_pair>
   <question>List all the repositories that have Python as their primary language.</question>
   <answer>repo1, repo2, repo3, data-pipeline, ml-tools</answer>
</qa_pair>
```

This question is poor because:
- Answer is a list that could be returned in any order
- Difficult to verify with direct string comparison
- LLM might format differently (JSON array, comma-separated, newline-separated)
- Better to ask for a specific aggregate (count) or superlative (most stars)

## Verification Process

After creating evaluations:

1. **Examine the XML file** to understand the schema
2. **Load each task instruction** and, working in parallel with the MCP server's tools, identify the correct answer by solving the task YOURSELF
3. **Flag any tasks** that require WRITE or DESTRUCTIVE operations
4. **Accumulate all CORRECT answers** and replace any incorrect answers in the document
5. **Remove any `<qa_pair>`** that requires WRITE or DESTRUCTIVE operations

Remember to parallelize solving tasks to avoid running out of context, then accumulate all answers and make changes to the file at the end.
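The verification steps can be sketched as a parallel solve followed by a single edit pass. `Attempt`, `verify`, and the stubbed `solve` function are hypothetical stand-ins for subagents that answer each question with the MCP server's tools.

```python
import xml.etree.ElementTree as ET
from collections.abc import Callable
from concurrent.futures import ThreadPoolExecutor
from typing import NamedTuple


class Attempt(NamedTuple):
    answer: str
    needs_write: bool  # True if solving required a WRITE or DESTRUCTIVE operation.


def verify(xml_text: str, solve: Callable[[str], Attempt]) -> str:
    """Solve all questions in parallel, then update the document once."""
    root = ET.fromstring(xml_text)
    pairs = root.findall("qa_pair")
    questions = [pair.findtext("question", default="") for pair in pairs]
    with ThreadPoolExecutor(max_workers=4) as pool:
        attempts = list(pool.map(solve, questions))  # map preserves input order.
    for pair, attempt in zip(pairs, attempts):
        if attempt.needs_write:
            root.remove(pair)
        else:
            pair.find("answer").text = attempt.answer
    return ET.tostring(root, encoding="unicode")


draft = (
    "<evaluation>"
    "<qa_pair><question>q1</question><answer>6</answer></qa_pair>"
    "<qa_pair><question>q2</question><answer>done</answer></qa_pair>"
    "</evaluation>"
)
# Hypothetical solver results keyed by question text.
results = {"q1": Attempt("7", False), "q2": Attempt("done", True)}

verified = verify(draft, lambda question: results[question])
print(verified)
```

In this run, `q1` has its answer corrected and `q2` is dropped because it needed a write.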

## Tips for Creating Quality Evaluations

1. **Think Hard and Plan Ahead** before generating tasks
2. **Parallelize Where Opportunity Arises** to speed up the process and manage context
3. **Focus on Realistic Use Cases** that humans would actually want to accomplish
4. **Create Challenging Questions** that test the limits of the MCP server's capabilities
5. **Ensure Stability** by using historical data and closed concepts
6. **Verify Answers** by solving the questions yourself using the MCP server tools
7. **Iterate and Refine** based on what you learn during the process

---

# Running Evaluations

After creating your evaluation file, you can use the provided evaluation harness to test your MCP server.

## Setup

1. **Install Dependencies**

   ```bash
   pip install -r scripts/requirements.txt
   ```

   Or install manually:
   ```bash
   pip install anthropic mcp
   ```

2. **Set API Key**

   ```bash
   export ANTHROPIC_API_KEY=your_api_key_here
   ```

## Evaluation File Format

Evaluation files use XML format with `<qa_pair>` elements:

```xml
<evaluation>
   <qa_pair>
      <question>Find the project created in Q2 2024 with the highest number of completed tasks. What is the project name?</question>
      <answer>Website Redesign</answer>
   </qa_pair>
   <qa_pair>
      <question>Search for issues labeled as "bug" that were closed in March 2024. Which user closed the most issues? Provide their username.</question>
      <answer>sarah_dev</answer>
   </qa_pair>
</evaluation>
```
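Checking the file before a run avoids spending API calls on a malformed evaluation. This is a minimal validation sketch under the format shown above; `load_pairs` is a hypothetical helper, not the harness's parser.

```python
import xml.etree.ElementTree as ET


def load_pairs(xml_text: str) -> list[tuple[str, str]]:
    """Parse qa_pair elements, raising if any question or answer is empty."""
    root = ET.fromstring(xml_text)  # Raises ET.ParseError on malformed XML.
    if root.tag != "evaluation":
        raise ValueError(f"expected <evaluation>, found <{root.tag}>")
    pairs = []
    for index, node in enumerate(root.findall("qa_pair"), start=1):
        question = (node.findtext("question") or "").strip()
        answer = (node.findtext("answer") or "").strip()
        if not question or not answer:
            raise ValueError(f"qa_pair {index} is missing a question or answer")
        pairs.append((question, answer))
    return pairs


sample = """
<evaluation>
   <qa_pair>
      <question>Which user closed the most bugs in March 2024?</question>
      <answer>sarah_dev</answer>
   </qa_pair>
</evaluation>
"""
print(load_pairs(sample))
```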

## Running the Evaluation Script

The evaluation script (`scripts/evaluation.py`) supports three transport types: stdio, sse, and http.

**Important:**
- **stdio transport**: The evaluation script automatically launches and manages the MCP server process for you. Do not run the server manually.
- **sse/http transports**: You must start the MCP server separately before running the evaluation. The script connects to the already-running server at the specified URL.

### 1. Local STDIO Server

For locally-run MCP servers (script launches the server automatically):

```bash
python scripts/evaluation.py \
  -t stdio \
  -c python \
  -a my_mcp_server.py \
  evaluation.xml
```

With environment variables:
```bash
python scripts/evaluation.py \
  -t stdio \
  -c python \
  -a my_mcp_server.py \
  -e API_KEY=abc123 \
  -e DEBUG=true \
  evaluation.xml
```

### 2. Server-Sent Events (SSE)

For SSE-based MCP servers (you must start the server first):

```bash
python scripts/evaluation.py \
  -t sse \
  -u https://example.com/mcp \
  -H "Authorization: Bearer token123" \
  -H "X-Custom-Header: value" \
  evaluation.xml
```

### 3. HTTP (Streamable HTTP)

For HTTP-based MCP servers (you must start the server first):

```bash
python scripts/evaluation.py \
  -t http \
  -u https://example.com/mcp \
  -H "Authorization: Bearer token123" \
  evaluation.xml
```

## Command-Line Options

```
usage: evaluation.py [-h] [-t {stdio,sse,http}] [-m MODEL] [-c COMMAND]
                     [-a ARGS [ARGS ...]] [-e ENV [ENV ...]] [-u URL]
                     [-H HEADERS [HEADERS ...]] [-o OUTPUT]
                     eval_file

positional arguments:
  eval_file             Path to evaluation XML file

optional arguments:
  -h, --help            Show help message
  -t, --transport       Transport type: stdio, sse, or http (default: stdio)
  -m, --model           Claude model to use (default: claude-3-7-sonnet-20250219)
  -o, --output          Output file for report (default: print to stdout)

stdio options:
  -c, --command         Command to run MCP server (e.g., python, node)
  -a, --args            Arguments for the command (e.g., server.py)
  -e, --env             Environment variables in KEY=VALUE format

sse/http options:
  -u, --url             MCP server URL
  -H, --header          HTTP headers in 'Key: Value' format
```

## Output

The evaluation script generates a detailed report including:

- **Summary Statistics**:
  - Accuracy (correct/total)
  - Average task duration
  - Average tool calls per task
  - Total tool calls

- **Per-Task Results**:
  - Prompt and expected response
  - Actual response from the agent
  - Whether the answer was correct (✅/❌)
  - Duration and tool call details
  - Agent's summary of its approach
  - Agent's feedback on the tools
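The summary statistics follow directly from the per-task results. This is a sketch of that relationship, not the script's reporting code; `TaskResult`, `summarize`, and the sample numbers are hypothetical.

```python
from statistics import fmean
from typing import NamedTuple


class TaskResult(NamedTuple):
    expected: str
    actual: str
    duration_s: float
    tool_calls: int


def summarize(results: list[TaskResult]) -> dict:
    """Aggregate per-task results into the four summary statistics."""
    correct = sum(result.expected == result.actual for result in results)
    return {
        "accuracy": f"{correct}/{len(results)}",
        "avg_duration_s": fmean(result.duration_s for result in results),
        "avg_tool_calls": fmean(result.tool_calls for result in results),
        "total_tool_calls": sum(result.tool_calls for result in results),
    }


# Hypothetical results, for illustration only.
results = [
    TaskResult("Website Redesign", "Website Redesign", 12.0, 4),
    TaskResult("sarah_dev", "alex_eng", 30.0, 15),
    TaskResult("7", "7", 18.0, 8),
]
print(summarize(results))
```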

### Save Report to File

```bash
python scripts/evaluation.py \
  -t stdio \
  -c python \
  -a my_server.py \
  -o evaluation_report.md \
  evaluation.xml
```

## Complete Example Workflow

Here's a complete example of creating and running an evaluation:

1. **Create your evaluation file** (`my_evaluation.xml`):

```xml
<evaluation>
   <qa_pair>
      <question>Find the user who created the most issues in January 2024. What is their username?</question>
      <answer>alice_developer</answer>
   </qa_pair>
   <qa_pair>
      <question>Among all pull requests merged in Q1 2024, which repository had the highest number? Provide the repository name.</question>
      <answer>backend-api</answer>
   </qa_pair>
   <qa_pair>
      <question>Find the project that was completed in December 2023 and had the longest duration from start to finish. How many days did it take?</question>
      <answer>127</answer>
   </qa_pair>
</evaluation>
```

2. **Install dependencies**:

```bash
pip install -r scripts/requirements.txt
export ANTHROPIC_API_KEY=your_api_key
```

3. **Run evaluation**:

```bash
python scripts/evaluation.py \
  -t stdio \
  -c python \
  -a github_mcp_server.py \
  -e GITHUB_TOKEN=ghp_xxx \
  -o github_eval_report.md \
  my_evaluation.xml
```

4. **Review the report** in `github_eval_report.md` to:
   - See which questions passed/failed
   - Read the agent's feedback on your tools
   - Identify areas for improvement
   - Iterate on your MCP server design

## Troubleshooting

### Connection Errors

If you get connection errors:
- **STDIO**: Verify the command and arguments are correct
- **SSE/HTTP**: Check the URL is accessible and headers are correct
- Ensure any required API keys are set in environment variables or headers
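For stdio servers, the command, script, and environment checks can be automated before a run. The `preflight` helper below is a hypothetical sketch that only looks for missing pieces; it does not start the server.

```python
import os
import shutil
from collections.abc import Mapping
from pathlib import Path


def preflight(
    command: str,
    script: str,
    required_env: list[str],
    env: Mapping[str, str] = os.environ,
) -> list[str]:
    """Return a list of problems that would likely break a stdio launch."""
    problems = []
    if shutil.which(command) is None:
        problems.append(f"command not found: {command}")
    if not Path(script).is_file():
        problems.append(f"script not found: {script}")
    # Treat empty values the same as unset variables.
    problems.extend(
        f"missing environment variable: {name}"
        for name in required_env
        if not env.get(name)
    )
    return problems


print(preflight("python", "my_mcp_server.py", ["ANTHROPIC_API_KEY"]))
```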

### Low Accuracy

If many evaluations fail:
- Review the agent's feedback for each task
- Check if tool descriptions are clear and comprehensive
- Verify input parameters are well-documented
- Consider whether tools return too much or too little data
- Ensure error messages are actionable

### Timeout Issues

If tasks are timing out:
- Use a more capable model (e.g., `claude-3-7-sonnet-20250219`)
- Check if tools are returning too much data
- Verify pagination is working correctly
- Consider simplifying complex questions
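Broken pagination can keep an agent requesting the same page repeatedly. A minimal check, assuming cursor-based pages with hypothetical `items` and `next_cursor` fields, is to walk the pages and watch for repeated cursors or duplicate items; `check_pagination` and `stuck_tool` are illustrative names.

```python
from collections.abc import Callable


def check_pagination(fetch_page: Callable[..., dict], max_pages: int = 100) -> list[str]:
    """Walk pages and report duplicate items, repeated cursors, or runaway paging."""
    seen_cursors, seen_ids, problems = set(), set(), []
    cursor = None
    for _ in range(max_pages):
        page = fetch_page(cursor)
        for item in page["items"]:
            if item["id"] in seen_ids:
                problems.append(f"duplicate item {item['id']}")
            seen_ids.add(item["id"])
        cursor = page.get("next_cursor")
        if cursor is None:
            return problems  # Reached the last page.
        if cursor in seen_cursors:
            problems.append(f"repeated cursor {cursor}")
            return problems
        seen_cursors.add(cursor)
    problems.append("page limit reached")
    return problems


def stuck_tool(cursor) -> dict:
    """Hypothetical tool that ignores the cursor and always returns the same page."""
    return {"items": [{"id": 1}], "next_cursor": "page-2"}


print(check_pagination(stuck_tool))  # ['duplicate item 1', 'repeated cursor page-2']
```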