# MCP Server Best Practices

## Quick Reference

### Server Naming
- **Python**: `{service}_mcp` (e.g., `slack_mcp`)
- **Node/TypeScript**: `{service}-mcp-server` (e.g., `slack-mcp-server`)

### Tool Naming
- Use snake_case with a service prefix
- Format: `{service}_{action}_{resource}`
- Examples: `slack_send_message`, `github_create_issue`

### Response Formats
- Support both JSON and Markdown formats
- JSON for programmatic processing
- Markdown for human readability

### Pagination
- Always respect the `limit` parameter
- Return `has_more`, `next_offset`, `total_count`
- Default to 20-50 items per page

### Transport
- **Streamable HTTP**: For remote servers, multi-client scenarios
- **stdio**: For local integrations, command-line tools
- Avoid the standalone HTTP+SSE transport (deprecated in favor of streamable HTTP)

---

## Server Naming Conventions

Follow these standardized naming patterns:

**Python**: Use format `{service}_mcp` (lowercase with underscores)
- Examples: `slack_mcp`, `github_mcp`, `jira_mcp`

**Node/TypeScript**: Use format `{service}-mcp-server` (lowercase with hyphens)
- Examples: `slack-mcp-server`, `github-mcp-server`, `jira-mcp-server`

The name should be general, describe the service being integrated, be easy to infer from the task description, and contain no version numbers.
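
A minimal sketch of both patterns. The `serverName` helper is hypothetical, and joining multi-word service names with the pattern's own separator is an assumption:

```typescript
type Runtime = "python" | "node";

// Hypothetical helper: derive a server name from the service name.
function serverName(service: string, runtime: Runtime): string {
  // Assumption: multi-word names are split on non-alphanumeric characters.
  const words = service.toLowerCase().split(/[^a-z0-9]+/).filter(Boolean);
  return runtime === "python"
    ? `${words.join("_")}_mcp`
    : `${words.join("-")}-mcp-server`;
}

console.log(serverName("Slack", "python")); // slack_mcp
console.log(serverName("Google Drive", "node")); // google-drive-mcp-server
```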

---

## Tool Naming and Design

### Tool Naming

1. **Use snake_case**: `search_users`, `create_project`, `get_channel_info`
2. **Include service prefix**: Anticipate that your MCP server may be used alongside other MCP servers
   - Use `slack_send_message` instead of just `send_message`
   - Use `github_create_issue` instead of just `create_issue`
3. **Be action-oriented**: Put a verb (get, list, search, create, etc.) directly after the service prefix
4. **Be specific**: Avoid generic names that could conflict with other servers
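
These rules can be checked mechanically against the `{service}_{action}_{resource}` format. A minimal sketch, assuming a hypothetical `checkToolName` helper and an illustrative (not exhaustive) verb list:

```typescript
// Assumption: illustrative verb list; extend it for your service.
const ACTION_VERBS = new Set([
  "get", "list", "search", "create", "update", "delete", "send",
]);

// Hypothetical helper: returns the problems found, or an empty array.
function checkToolName(name: string, service: string): string[] {
  const problems: string[] = [];
  if (!/^[a-z][a-z0-9]*(_[a-z0-9]+)*$/.test(name)) {
    problems.push("use snake_case");
  }
  const prefix = `${service}_`;
  if (!name.startsWith(prefix)) {
    problems.push(`start with "${prefix}"`);
    return problems; // Without the prefix, the action cannot be located.
  }
  const [action, ...resource] = name.slice(prefix.length).split("_");
  if (!ACTION_VERBS.has(action)) problems.push("follow the prefix with a verb");
  if (resource.length === 0) problems.push("name the resource");
  return problems;
}

console.log(checkToolName("slack_send_message", "slack").length); // 0
console.log(checkToolName("send_message", "slack")[0]); // start with "slack_"
```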

### Tool Design

- Describe what each tool does narrowly and unambiguously
- Keep each description matched to what the tool actually does
- Provide tool annotations (`readOnlyHint`, `destructiveHint`, `idempotentHint`, `openWorldHint`)
- Keep each tool focused on a single, atomic operation
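
One way these points might look in a tool definition. The tool name, its parameters, and its description are hypothetical; the input is described with JSON Schema:

```typescript
// Hypothetical tool definition; names and parameters are illustrative.
const listIssuesTool = {
  name: "github_list_issues",
  // States what the tool does and what it does not do.
  description:
    "List issues in one GitHub repository, filtered by state. " +
    "Does not search across repositories or return comments.",
  inputSchema: {
    type: "object",
    properties: {
      owner: { type: "string", description: "Repository owner" },
      repo: { type: "string", description: "Repository name" },
      state: { type: "string", enum: ["open", "closed", "all"] },
    },
    required: ["owner", "repo"],
  },
  annotations: {
    readOnlyHint: true, // Listing changes nothing.
    destructiveHint: false,
    idempotentHint: true,
    openWorldHint: true, // Calls an external service.
  },
};

console.log(listIssuesTool.name); // github_list_issues
```

Naming the exclusions in the description helps a client pick a different tool when it needs comments or a cross-repository search.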

---

## Response Formats

All tools that return data should support multiple formats:

### JSON Format (`response_format="json"`)
- Machine-readable structured data
- Include all available fields and metadata
- Consistent field names and types
- Use for programmatic processing

### Markdown Format (`response_format="markdown"`, typically default)
- Human-readable formatted text
- Use headers, lists, and formatting for clarity
- Convert timestamps to human-readable format
- Show display names with IDs in parentheses
- Omit verbose metadata
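
A minimal sketch that renders the same data in both formats. The `User` fields and the `formatUsers` helper are hypothetical, and timestamps are assumed to be Unix seconds:

```typescript
// Hypothetical record shape.
interface User {
  id: string;
  displayName: string;
  createdAt: number; // Assumption: Unix timestamp in seconds.
  avatarUrl: string; // Verbose metadata, omitted from Markdown.
}

type ResponseFormat = "json" | "markdown";

// Hypothetical helper: Markdown is the default format.
function formatUsers(users: User[], format: ResponseFormat = "markdown"): string {
  if (format === "json") {
    return JSON.stringify({ users }, null, 2); // Every field, unchanged.
  }
  const lines = users.map((user) => {
    // Keep "YYYY-MM-DDTHH:MM" and swap the "T" for a space.
    const created = new Date(user.createdAt * 1000)
      .toISOString()
      .slice(0, 16)
      .replace("T", " ");
    return `- ${user.displayName} (${user.id}), created ${created} UTC`;
  });
  return ["## Users", ...lines].join("\n");
}

const sampleUsers: User[] = [
  { id: "U123", displayName: "Ada", createdAt: 0, avatarUrl: "https://example.com/a.png" },
];
console.log(formatUsers(sampleUsers));
// ## Users
// - Ada (U123), created 1970-01-01 00:00 UTC
```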

---

## Pagination

For tools that list resources:

- **Always respect the `limit` parameter**
- **Implement pagination**: Use `offset` or cursor-based pagination
- **Return pagination metadata**: Include `has_more`, `next_offset`/`next_cursor`, `total_count`
- **Never load all results into memory**: Fetch only the requested page, especially for large datasets
- **Default to reasonable limits**: 20-50 items per page is typical

Example pagination response:
```json
{
  "total": 150,
  "count": 20,
  "offset": 0,
  "items": [...],
  "has_more": true,
  "next_offset": 20
}
```
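
A minimal sketch of offset pagination using the metadata fields listed in this section. The `paginate` helper, the `fetchPage` callback, and the cap of 100 items are assumptions, and the callback is synchronous only for brevity:

```typescript
interface Page<T> {
  total_count: number;
  count: number;
  offset: number;
  items: T[];
  has_more: boolean;
  next_offset: number | null;
}

// Hypothetical backend call that returns one page plus the overall total.
type FetchPage<T> = (offset: number, limit: number) => { items: T[]; total: number };

const DEFAULT_LIMIT = 20;
const MAX_LIMIT = 100; // Assumption: upper bound chosen for this sketch.

function paginate<T>(fetchPage: FetchPage<T>, offset = 0, limit = DEFAULT_LIMIT): Page<T> {
  const safeLimit = Math.min(Math.max(limit, 1), MAX_LIMIT);
  const { items, total } = fetchPage(offset, safeLimit); // Loads one page only.
  const end = offset + items.length;
  // An empty page ends iteration, so clients cannot loop on the same offset.
  const hasMore = items.length > 0 && end < total;
  return {
    total_count: total,
    count: items.length,
    offset,
    items,
    has_more: hasMore,
    next_offset: hasMore ? end : null,
  };
}

// Stand-in backend holding the numbers 0 to 149, generated per page.
const fetchNumbers: FetchPage<number> = (offset, limit) => {
  const size = Math.max(0, Math.min(limit, 150 - offset));
  return { items: Array.from({ length: size }, (_, i) => offset + i), total: 150 };
};

console.log(paginate(fetchNumbers).next_offset); // 20
console.log(paginate(fetchNumbers, 140).has_more); // false
```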

---

## Transport Options

### Streamable HTTP

**Best for**: Remote servers, web services, multi-client scenarios

**Characteristics**:
- Bidirectional communication over HTTP
- Supports multiple simultaneous clients
- Can be deployed as a web service
- Enables server-to-client notifications

**Use when**:
- Serving multiple clients simultaneously
- Deploying as a cloud service
- Integrating with web applications

### stdio

**Best for**: Local integrations, command-line tools

**Characteristics**:
- Standard input/output stream communication
- Simple setup, no network configuration needed
- Runs as a subprocess of the client

**Use when**:
- Building tools for local development environments
- Integrating with desktop applications
- Serving a single user in a single session

**Note**: stdio servers should NOT log to stdout (use stderr for logging)
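
A minimal sketch for a Node.js server, where `console.log` writes to stdout and `console.error` writes to stderr. The `log` and `formatLog` helpers and the JSON line format are hypothetical:

```typescript
type LogLevel = "info" | "warn" | "error";

// Hypothetical format: one JSON object per log line.
function formatLog(level: LogLevel, message: string): string {
  return JSON.stringify({ level, message });
}

// Hypothetical helper: every level goes to stderr, leaving stdout untouched.
function log(level: LogLevel, message: string): void {
  console.error(formatLog(level, message));
}

log("info", "server started");
```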

### Transport Selection

| Criterion | stdio | Streamable HTTP |
|-----------|-------|-----------------|
| **Deployment** | Local | Usually remote |
| **Clients** | Single | Multiple |
| **Complexity** | Low | Medium |
| **Real-time** | No | Yes |

---

## Security Best Practices

### Authentication and Authorization

**OAuth 2.1**:
- Use OAuth 2.1 over HTTPS, with TLS certificates from recognized certificate authorities
- Validate access tokens before processing requests
- Accept only tokens issued for your server (check the token's audience)
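
A minimal sketch of the expiry and audience checks, assuming JWT access tokens whose signature and issuer a token library has already verified. The `acceptToken` helper and the server URI are hypothetical:

```typescript
// Assumption: these claims come from a token whose signature and issuer
// were already verified. Never run this check on unverified claims.
interface VerifiedClaims {
  aud: string | string[]; // JWT allows a single audience or a list.
  exp: number; // Expiry as Unix seconds.
}

// Hypothetical helper: true only for unexpired tokens meant for this server.
function acceptToken(claims: VerifiedClaims, serverUri: string, nowSeconds: number): boolean {
  const audiences = Array.isArray(claims.aud) ? claims.aud : [claims.aud];
  return nowSeconds < claims.exp && audiences.includes(serverUri);
}

const SERVER_URI = "https://mcp.example.com"; // Hypothetical server identifier.
console.log(acceptToken({ aud: SERVER_URI, exp: 2000 }, SERVER_URI, 1000)); // true
console.log(acceptToken({ aud: "https://other.example.com", exp: 2000 }, SERVER_URI, 1000)); // false
```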

**API Keys**:
- Store API keys in environment variables, never in code
- Validate keys on server startup
- Provide clear error messages when authentication fails
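
A minimal sketch of a startup check that fails fast when the key is missing. The `requireApiKey` helper and the `SERVICE_API_KEY` variable name are hypothetical:

```typescript
// Hypothetical helper: read a key from the environment or fail at startup.
function requireApiKey(env: Record<string, string | undefined>, name: string): string {
  const value = env[name]?.trim();
  if (!value) {
    // Name the variable so the fix is obvious; never print a key's value.
    throw new Error(`Missing ${name}. Set it in the environment before starting the server.`);
  }
  return value;
}

// At startup in Node.js (hypothetical variable name):
// const apiKey = requireApiKey(process.env, "SERVICE_API_KEY");
```

This only confirms that a key is present. Confirming that the service accepts it takes an authenticated call to that service.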

### Input Validation

- Sanitize file paths to prevent directory traversal
- Validate URLs and external identifiers
- Check parameter sizes and ranges
- Prevent command injection: pass arguments as a list instead of building shell strings from input
- Use schema validation (Pydantic/Zod) for all inputs
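
Directory traversal is easy to get wrong with string matching alone. A minimal sketch that resolves the path first and then checks containment, assuming Node.js; the `resolveInside` helper and the `/srv/data` root are hypothetical:

```typescript
import * as path from "node:path";

// Hypothetical helper: resolve userPath and reject anything outside root.
function resolveInside(root: string, userPath: string): string {
  const base = path.resolve(root);
  const target = path.resolve(base, userPath); // Collapses "." and ".." segments.
  const relative = path.relative(base, target);
  const escapes =
    relative === ".." ||
    relative.startsWith(`..${path.sep}`) ||
    path.isAbsolute(relative); // A different drive on Windows.
  if (escapes) {
    throw new Error("Path is outside the allowed directory.");
  }
  return target;
}

console.log(resolveInside("/srv/data", "reports/q1.txt"));
```

The check is lexical and does not follow symbolic links. If the directory can contain links, resolve them with `fs.realpath` before checking containment.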

### Error Handling

- Don't expose internal error details (stack traces, file paths, queries) to clients
- Log security-relevant errors server-side
- Write error messages that help the caller recover without revealing system internals
- Clean up resources after errors
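
One way to separate safe messages from internal ones is a dedicated error class. A minimal sketch; `UserFacingError`, `runSafely`, and the generic message text are hypothetical:

```typescript
// Hypothetical marker class: its message was written for clients to read.
class UserFacingError extends Error {}

// Hypothetical wrapper around a tool's logic.
function runSafely(
  operation: () => string,
  cleanup: () => void,
): { ok: boolean; text: string } {
  try {
    return { ok: true, text: operation() };
  } catch (error: unknown) {
    console.error(error); // Full details stay in the server-side log.
    const text =
      error instanceof UserFacingError
        ? error.message
        : "The operation failed. Check the inputs and try again.";
    return { ok: false, text };
  } finally {
    cleanup(); // Runs on success and on failure.
  }
}

console.log(runSafely(() => "done", () => {}).text); // done
```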

### DNS Rebinding Protection

For streamable HTTP servers running locally:
- Enable DNS rebinding protection
- Validate the `Origin` header on all incoming connections
- Bind to `127.0.0.1` rather than `0.0.0.0` so that only the local machine can connect
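
A minimal sketch of these checks on a plain Node.js HTTP server. The port, the allowlists, the helper names, the extra `Host` check, and the choice to admit requests that carry no `Origin` header are all assumptions:

```typescript
import { createServer } from "node:http";

const PORT = 3000; // Assumption: illustrative port.
const ALLOWED_HOSTS = new Set([`127.0.0.1:${PORT}`, `localhost:${PORT}`]);
const ALLOWED_ORIGINS = new Set([`http://127.0.0.1:${PORT}`, `http://localhost:${PORT}`]);

// Hypothetical helper: exact matches only, no substring checks.
function isAllowedRequest(host: string | undefined, origin: string | undefined): boolean {
  // A rebound domain still sends its own name in Host, so it fails here.
  if (host === undefined || !ALLOWED_HOSTS.has(host)) return false;
  // Assumption: non-browser clients may omit Origin, so absence is allowed.
  return origin === undefined || ALLOWED_ORIGINS.has(origin);
}

// Hypothetical entry point; call it to start listening.
function startServer() {
  return createServer((req, res) => {
    if (!isAllowedRequest(req.headers.host, req.headers.origin)) {
      res.writeHead(403).end();
      return;
    }
    res.writeHead(200).end("ok"); // Placeholder for the MCP request handler.
  }).listen(PORT, "127.0.0.1"); // Loopback interface only.
}

console.log(isAllowedRequest("localhost:3000", "http://evil.example")); // false
```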

---

## Tool Annotations

Provide annotations to help clients understand tool behavior:

| Annotation | Type | Default | Description |
|-----------|------|---------|-------------|
| `readOnlyHint` | boolean | false | Tool does not modify its environment |
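| `destructiveHint` | boolean | true | Tool may perform destructive updates (meaningful only when `readOnlyHint` is false) |
| `idempotentHint` | boolean | false | Repeated calls with the same arguments have no additional effect (meaningful only when `readOnlyHint` is false) |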
| `openWorldHint` | boolean | true | Tool interacts with external entities |

**Important**: Annotations are hints, not security guarantees. Clients should not make security-critical decisions based solely on annotations.
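
The defaults are conservative: a tool with no annotations is treated as potentially destructive. A minimal sketch of how a client might apply them; `withDefaults` and `showWarning` are hypothetical helpers:

```typescript
interface ToolAnnotations {
  readOnlyHint?: boolean;
  destructiveHint?: boolean;
  idempotentHint?: boolean;
  openWorldHint?: boolean;
}

// Hypothetical helper: fill omitted annotations with the table's defaults.
function withDefaults(hints: ToolAnnotations = {}): Required<ToolAnnotations> {
  return {
    readOnlyHint: hints.readOnlyHint ?? false,
    destructiveHint: hints.destructiveHint ?? true,
    idempotentHint: hints.idempotentHint ?? false,
    openWorldHint: hints.openWorldHint ?? true,
  };
}

// Hypothetical helper for display only; it is not an access control check.
function showWarning(hints?: ToolAnnotations): boolean {
  const resolved = withDefaults(hints);
  return !resolved.readOnlyHint && resolved.destructiveHint;
}

console.log(showWarning()); // true
console.log(showWarning({ readOnlyHint: true })); // false
```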

---

## Error Handling

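- Use standard JSON-RPC error codes for protocol-level errors (e.g., malformed requests, unknown tools)
- Report tool execution errors inside the result object with `isError: true`, not as protocol-level errors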
- Provide helpful, specific error messages with suggested next steps
- Don't expose internal implementation details
- Clean up resources properly on errors

Example error handling:
```typescript
try {
  const result = performOperation();
  return { content: [{ type: "text", text: result }] };
} catch (error) {
  return {
    isError: true,
    content: [{
      type: "text",
      text: `Error: ${error.message}. Try using filter='active_only' to reduce results.`
    }]
  };
}
```
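
To contrast the two error channels, here is a minimal sketch of a dispatcher. `-32602` is the standard JSON-RPC "Invalid params" code; the `callTool` function, the handler map, and the message text are hypothetical, and an SDK would normally build these envelopes for you:

```typescript
interface JsonRpcResponse {
  jsonrpc: "2.0";
  id: number;
  result?: { content: Array<{ type: "text"; text: string }>; isError?: boolean };
  error?: { code: number; message: string };
}

const INVALID_PARAMS = -32602; // Standard JSON-RPC error code.

// Hypothetical dispatcher over a map of tool handlers.
function callTool(id: number, name: string, tools: Map<string, () => string>): JsonRpcResponse {
  const handler = tools.get(name);
  if (handler === undefined) {
    // Protocol-level error: the request names a tool that does not exist.
    return { jsonrpc: "2.0", id, error: { code: INVALID_PARAMS, message: `Unknown tool: ${name}` } };
  }
  try {
    return { jsonrpc: "2.0", id, result: { content: [{ type: "text", text: handler() }] } };
  } catch (error: unknown) {
    console.error(error); // Details go to the server-side log.
    // Tool error: a normal result that the caller can read and act on.
    const text = `${name} failed. Check the arguments and try again.`;
    return { jsonrpc: "2.0", id, result: { isError: true, content: [{ type: "text", text }] } };
  }
}

console.log(callTool(1, "slack_missing_tool", new Map()).error?.code); // -32602
```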

---

## Testing Requirements

Comprehensive testing should cover:

- **Functional testing**: Verify correct results for valid inputs and clear rejection of invalid ones
- **Integration testing**: Test interaction with external systems
- **Security testing**: Validate auth, input sanitization, rate limiting
- **Performance testing**: Check behavior under load, timeouts
- **Error handling**: Ensure proper error reporting and cleanup
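
A minimal sketch of the functional case as a table-driven test with no test framework. The `parseLimit` function and its 1-50 range are hypothetical:

```typescript
// Hypothetical function under test; the range and default are assumptions.
function parseLimit(value: unknown): number {
  if (value === undefined) return 20;
  if (typeof value !== "number" || !Number.isInteger(value) || value < 1 || value > 50) {
    throw new RangeError("limit must be an integer between 1 and 50");
  }
  return value;
}

// Returns a description of each failing case; empty means all cases passed.
function runLimitTests(): string[] {
  const failures: string[] = [];
  const valid: Array<[unknown, number]> = [[undefined, 20], [1, 1], [50, 50]];
  for (const [input, expected] of valid) {
    if (parseLimit(input) !== expected) failures.push(`wrong result for ${input}`);
  }
  // Boundary values, a fraction, and wrong types should all be rejected.
  const invalid: unknown[] = [0, 51, 2.5, "10", null];
  for (const input of invalid) {
    try {
      parseLimit(input);
      failures.push(`accepted ${input}`);
    } catch (error: unknown) {
      if (!(error instanceof RangeError)) failures.push(`wrong error for ${input}`);
    }
  }
  return failures;
}

console.log(runLimitTests().length); // 0
```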

---

## Documentation Requirements

- Provide clear documentation of all tools and capabilities
- Include working examples (at least 3 per major feature)
- Document security considerations
- Specify required permissions and access levels
- Document rate limits and performance characteristics
