# Node/TypeScript MCP Server Implementation Guide

> **This guide covers v1 of the TypeScript SDK (`@modelcontextprotocol/sdk`).** Use it only for projects that already depend on v1. For new servers, use the [v2 guide](./node_mcp_server_v2.md).

## Overview

This document provides Node/TypeScript-specific best practices and examples for implementing MCP servers using the MCP TypeScript SDK. It covers project structure, server setup, tool registration patterns, input validation with Zod, error handling, and complete working examples.

---

## Quick Reference

### Key Imports
```typescript
import { McpServer } from "@modelcontextprotocol/sdk/server/mcp.js";
import { StreamableHTTPServerTransport } from "@modelcontextprotocol/sdk/server/streamableHttp.js";
import { StdioServerTransport } from "@modelcontextprotocol/sdk/server/stdio.js";
import express from "express";
import { z } from "zod";
```

### Server Initialization
```typescript
const server = new McpServer({
  name: "service-mcp-server",
  version: "1.0.0"
});
```

### Tool Registration Pattern
```typescript
server.registerTool(
  "tool_name",
  {
    title: "Tool Display Name",
    description: "What the tool does",
    inputSchema: { param: z.string() },
    outputSchema: { result: z.string() }
  },
  async ({ param }) => {
    const output = { result: `Processed: ${param}` };
    return {
      content: [{ type: "text", text: JSON.stringify(output) }],
      structuredContent: output // Modern pattern for structured data
    };
  }
);
```

---

## MCP TypeScript SDK

The official MCP TypeScript SDK provides:
- `McpServer` class for server initialization
- `registerTool` method for tool registration
- Zod schema integration for runtime input validation
- Type-safe tool handler implementations

**IMPORTANT - Use Modern APIs Only:**
- **DO use**: `server.registerTool()`, `server.registerResource()`, `server.registerPrompt()`
- **DO NOT use**: Old deprecated APIs such as `server.tool()`, `server.setRequestHandler(ListToolsRequestSchema, ...)`, or manual handler registration
- The `register*` methods provide better type safety, automatic schema handling, and are the recommended approach

See the MCP SDK documentation in the references for complete details.

## Server Naming Convention

Node/TypeScript MCP servers must follow this naming pattern:
- **Format**: `{service}-mcp-server` (lowercase with hyphens)
- **Examples**: `github-mcp-server`, `jira-mcp-server`, `stripe-mcp-server`

The name should be:
- General (not tied to specific features)
- Descriptive of the service/API being integrated
- Easy to infer from the task description
- Without version numbers or dates
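
The format and version rules can be checked mechanically. A minimal sketch, assuming that a segment such as `v2` or `2024` counts as a version or date; `isValidServerName` is a hypothetical helper, not part of the SDK:

```typescript
// Hypothetical helper: checks the `{service}-mcp-server` convention
function isValidServerName(serverName: string): boolean {
  // Lowercase alphanumeric segments joined by hyphens, ending in "-mcp-server"
  const match = /^([a-z0-9]+(?:-[a-z0-9]+)*)-mcp-server$/.exec(serverName);
  if (!match) return false;

  // Assumption: segments like "v2" or "2024" are versions or dates
  return !match[1].split("-").some((part) => /^v?\d+$/.test(part));
}

console.log(isValidServerName("github-mcp-server"));   // true
console.log(isValidServerName("jira-v2-mcp-server"));  // false
```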

## Project Structure

Create the following structure for Node/TypeScript MCP servers:

```
{service}-mcp-server/
├── package.json
├── tsconfig.json
├── README.md
├── src/
│   ├── index.ts          # Main entry point with McpServer initialization
│   ├── types.ts          # TypeScript type definitions and interfaces
│   ├── tools/            # Tool implementations (one file per domain)
│   ├── services/         # API clients and shared utilities
│   ├── schemas/          # Zod validation schemas
│   └── constants.ts      # Shared constants (API_URL, CHARACTER_LIMIT, etc.)
└── dist/                 # Built JavaScript files (entry point: dist/index.js)
```

## Tool Implementation

### Tool Naming

Use snake_case for tool names (e.g., "search_users", "create_project", "get_channel_info") with clear, action-oriented names.

**Avoid Naming Conflicts**: Include the service context to prevent overlaps:
- Use "slack_send_message" instead of just "send_message"
- Use "github_create_issue" instead of just "create_issue"
- Use "asana_list_tasks" instead of just "list_tasks"
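
One way to keep the prefix consistent is to build every tool name in a single place. A minimal sketch, where `buildToolName` is a hypothetical helper that fails at startup if a name is not snake_case:

```typescript
// Hypothetical helper: prefixes an action with the service name
function buildToolName(service: string, action: string): string {
  const toolName = `${service}_${action}`;

  // Require lowercase segments separated by single underscores
  if (!/^[a-z][a-z0-9]*(?:_[a-z0-9]+)+$/.test(toolName)) {
    throw new Error(`Tool name must be snake_case: ${toolName}`);
  }
  return toolName;
}

console.log(buildToolName("slack", "send_message"));  // slack_send_message
```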

### Tool Structure

Tools are registered using the `registerTool` method with the following requirements:
- Use Zod schemas for runtime input validation and type safety
- The `description` field must be explicitly provided - JSDoc comments are NOT automatically extracted
- Explicitly provide `title`, `description`, `inputSchema`, and `annotations`
- The `inputSchema` must be a Zod schema object (not a JSON schema)
- Type all parameters and return values explicitly

```typescript
import { McpServer } from "@modelcontextprotocol/sdk/server/mcp.js";
import { z } from "zod";

const server = new McpServer({
  name: "example-mcp",
  version: "1.0.0"
});

// Zod schema for input validation
const UserSearchInputSchema = z.object({
  query: z.string()
    .min(2, "Query must be at least 2 characters")
    .max(200, "Query must not exceed 200 characters")
    .describe("Search string to match against names/emails"),
  limit: z.number()
    .int()
    .min(1)
    .max(100)
    .default(20)
    .describe("Maximum results to return"),
  offset: z.number()
    .int()
    .min(0)
    .default(0)
    .describe("Number of results to skip for pagination"),
  response_format: z.nativeEnum(ResponseFormat)
    .default(ResponseFormat.MARKDOWN)
    .describe("Output format: 'markdown' for human-readable or 'json' for machine-readable")
}).strict();

// Type definition from Zod schema
type UserSearchInput = z.infer<typeof UserSearchInputSchema>;

server.registerTool(
  "example_search_users",
  {
    title: "Search Example Users",
    description: `Search for users in the Example system by name, email, or team.

This tool searches across all user profiles in the Example platform, supporting partial matches and various search filters. It does NOT create or modify users, only searches existing ones.

Args:
  - query (string): Search string to match against names/emails
  - limit (number): Maximum results to return, between 1-100 (default: 20)
  - offset (number): Number of results to skip for pagination (default: 0)
  - response_format ('markdown' | 'json'): Output format (default: 'markdown')

Returns:
  For JSON format: Structured data with schema:
  {
    "total": number,           // Total number of matches found
    "count": number,           // Number of results in this response
    "offset": number,          // Current pagination offset
    "users": [
      {
        "id": string,          // User ID (e.g., "U123456789")
        "name": string,        // Full name (e.g., "John Doe")
        "email": string,       // Email address
        "team": string,        // Team name (optional)
        "active": boolean      // Whether user is active
      }
    ],
    "has_more": boolean,       // Whether more results are available
    "next_offset": number      // Offset for next page (if has_more is true)
  }

Examples:
  - Use when: "Find all marketing team members" -> params with query="team:marketing"
  - Use when: "Search for John's account" -> params with query="john"
  - Don't use when: You need to create a user (use example_create_user instead)

Error Handling:
  - Returns "Error: Rate limit exceeded" if too many requests (429 status)
  - Returns "No users found matching '<query>'" if search returns empty`,
    inputSchema: UserSearchInputSchema,
    annotations: {
      readOnlyHint: true,
      destructiveHint: false,
      idempotentHint: true,
      openWorldHint: true
    }
  },
  async (params: UserSearchInput) => {
    try {
      // Input validation is handled by Zod schema
      // Make API request using validated parameters
      const data = await makeApiRequest<any>(
        "users/search",
        "GET",
        undefined,
        {
          q: params.query,
          limit: params.limit,
          offset: params.offset
        }
      );

      const users = data.users || [];
      const total = data.total || 0;

      if (!users.length) {
        return {
          content: [{
            type: "text",
            text: `No users found matching '${params.query}'`
          }]
        };
      }

      // Prepare structured output
      const output = {
        total,
        count: users.length,
        offset: params.offset,
        users: users.map((user: any) => ({
          id: user.id,
          name: user.name,
          email: user.email,
          ...(user.team ? { team: user.team } : {}),
          active: user.active ?? true
        })),
        has_more: total > params.offset + users.length,
        ...(total > params.offset + users.length ? {
          next_offset: params.offset + users.length
        } : {})
      };

      // Format text representation based on requested format
      let textContent: string;
      if (params.response_format === ResponseFormat.MARKDOWN) {
        const lines = [`# User Search Results: '${params.query}'`, "",
          `Found ${total} users (showing ${users.length})`, ""];
        for (const user of users) {
          lines.push(`## ${user.name} (${user.id})`);
          lines.push(`- **Email**: ${user.email}`);
          if (user.team) lines.push(`- **Team**: ${user.team}`);
          lines.push("");
        }
        textContent = lines.join("\n");
      } else {
        textContent = JSON.stringify(output, null, 2);
      }

      return {
        content: [{ type: "text", text: textContent }],
        structuredContent: output // Modern pattern for structured data
      };
    } catch (error) {
      return {
        isError: true, // Marks the result as a failed tool call
        content: [{
          type: "text",
          text: handleApiError(error)
        }]
      };
    }
  }
);
```

## Zod Schemas for Input Validation

Zod provides runtime type validation:

```typescript
import { z } from "zod";

// Basic schema with validation
const CreateUserSchema = z.object({
  name: z.string()
    .min(1, "Name is required")
    .max(100, "Name must not exceed 100 characters"),
  email: z.string()
    .email("Invalid email format"),
  age: z.number()
    .int("Age must be a whole number")
    .min(0, "Age cannot be negative")
    .max(150, "Age cannot be greater than 150")
}).strict();  // Use .strict() to forbid extra fields

// Enums
enum ResponseFormat {
  MARKDOWN = "markdown",
  JSON = "json"
}

const SearchSchema = z.object({
  response_format: z.nativeEnum(ResponseFormat)
    .default(ResponseFormat.MARKDOWN)
    .describe("Output format")
});

// Optional fields with defaults
const PaginationSchema = z.object({
  limit: z.number()
    .int()
    .min(1)
    .max(100)
    .default(20)
    .describe("Maximum results to return"),
  offset: z.number()
    .int()
    .min(0)
    .default(0)
    .describe("Number of results to skip")
});
```

## Response Format Options

Support multiple output formats for flexibility:

```typescript
enum ResponseFormat {
  MARKDOWN = "markdown",
  JSON = "json"
}

const inputSchema = z.object({
  query: z.string(),
  response_format: z.nativeEnum(ResponseFormat)
    .default(ResponseFormat.MARKDOWN)
    .describe("Output format: 'markdown' for human-readable or 'json' for machine-readable")
});
```

**Markdown format**:
- Use headers, lists, and formatting for clarity
- Convert timestamps to human-readable format
- Show display names with IDs in parentheses
- Omit verbose metadata
- Group related information logically

**JSON format**:
- Return complete, structured data suitable for programmatic processing
- Include all available fields and metadata
- Use consistent field names and types
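
The two sets of guidelines can be applied to the same record. A minimal sketch, assuming a hypothetical `Project` shape and `formatProject` helper; the string union mirrors the values of `ResponseFormat`:

```typescript
type OutputFormat = "markdown" | "json";

// Hypothetical record returned by the upstream API
interface Project {
  id: string;
  name: string;
  createdAt: number;  // Milliseconds since the Unix epoch (assumption)
  etag: string;       // Verbose metadata, useful only to programs
}

function formatProject(project: Project, format: OutputFormat): string {
  // JSON: return every field unchanged
  if (format === "json") return JSON.stringify(project, null, 2);

  // Markdown: name with ID in parentheses, readable UTC date, no etag
  const created = new Date(project.createdAt).toISOString().slice(0, 10);
  return [`## ${project.name} (${project.id})`, `- **Created**: ${created}`].join("\n");
}
```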

## Pagination Implementation

For tools that list resources:

```typescript
const ListSchema = z.object({
  limit: z.number().int().min(1).max(100).default(20),
  offset: z.number().int().min(0).default(0)
});

async function listItems(params: z.infer<typeof ListSchema>) {
  const data = await apiRequest(params.limit, params.offset);

  const response = {
    total: data.total,
    count: data.items.length,
    offset: params.offset,
    items: data.items,
    has_more: data.total > params.offset + data.items.length,
    next_offset: data.total > params.offset + data.items.length
      ? params.offset + data.items.length
      : undefined
  };

  return JSON.stringify(response, null, 2);
}
```
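
Because every list tool repeats the same `has_more` and `next_offset` arithmetic, it can be worth extracting. A minimal sketch, where `Page` and `buildPage` are hypothetical names:

```typescript
// Hypothetical envelope using the same field names as listItems
interface Page<T> {
  total: number;
  count: number;
  offset: number;
  items: T[];
  has_more: boolean;
  next_offset?: number;
}

function buildPage<T>(items: T[], total: number, offset: number): Page<T> {
  const end = offset + items.length;

  // An empty page never reports more results, even if `total` is stale
  const hasMore = items.length > 0 && end < total;

  return {
    total,
    count: items.length,
    offset,
    items,
    has_more: hasMore,
    ...(hasMore ? { next_offset: end } : {})
  };
}

console.log(buildPage(["c", "d"], 5, 2).next_offset);  // 4
```

The empty-page check keeps a client that follows `next_offset` from requesting the same offset forever.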

## Character Limits and Truncation

Add a `CHARACTER_LIMIT` constant to prevent overwhelming responses:

```typescript
// At module level in constants.ts
export const CHARACTER_LIMIT = 25000;  // Maximum response size in characters

async function searchTool(params: SearchInput) {
  let result = generateResponse(data);

  // Check character limit and truncate if needed
  if (result.length > CHARACTER_LIMIT) {
    const truncatedData = data.slice(0, Math.max(1, data.length / 2));
    response.data = truncatedData;
    response.truncated = true;
    response.truncation_message =
      `Response truncated from ${data.length} to ${truncatedData.length} items. ` +
      `Use 'offset' parameter or add filters to see more results.`;
    result = JSON.stringify(response, null, 2);
  }

  return result;
}
```
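
Dropping items keeps JSON output valid. Markdown output can instead be cut at a line boundary. A minimal sketch, assuming the limit is larger than the notice text; `truncateText` is a hypothetical helper:

```typescript
// Hypothetical helper: truncates markdown without splitting a line where possible
function truncateText(text: string, limit: number): string {
  if (text.length <= limit) return text;

  const notice = "\n\n[Truncated. Use 'offset' or add filters to see more results.]";

  // Reserve room for the notice so the final string stays within the limit
  const budget = Math.max(0, limit - notice.length);

  // Cut at the last newline inside the budget, or hard-cut if there is none
  const lastBreak = text.lastIndexOf("\n", budget);
  const cut = lastBreak > 0 ? lastBreak : budget;

  return text.slice(0, cut) + notice;
}
```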

## Error Handling

Provide clear, actionable error messages:

```typescript
import axios, { AxiosError } from "axios";

function handleApiError(error: unknown): string {
  if (error instanceof AxiosError) {
    if (error.response) {
      switch (error.response.status) {
        case 404:
          return "Error: Resource not found. Please check the ID is correct.";
        case 403:
          return "Error: Permission denied. You don't have access to this resource.";
        case 429:
          return "Error: Rate limit exceeded. Please wait before making more requests.";
        default:
          return `Error: API request failed with status ${error.response.status}`;
      }
    } else if (error.code === "ECONNABORTED") {
      return "Error: Request timed out. Please try again.";
    }
  }
  return `Error: Unexpected error occurred: ${error instanceof Error ? error.message : String(error)}`;
}
```
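
MCP tool results carry an `isError` flag so that the model can see a failure and react to it. A minimal sketch of a wrapper that sets the flag in one place; `withErrorHandling` and `TextToolResult` are hypothetical names, and the type covers only text results:

```typescript
// Hypothetical subset of an MCP tool result
type TextToolResult = {
  content: { type: "text"; text: string }[];
  isError?: boolean;
};

// Hypothetical wrapper: turns a thrown error into an error result
function withErrorHandling<P>(
  handler: (params: P) => Promise<TextToolResult>,
  describe: (error: unknown) => string
): (params: P) => Promise<TextToolResult> {
  return async (params) => {
    try {
      // `await` is required here so that rejections reach the catch block
      return await handler(params);
    } catch (error) {
      return { isError: true, content: [{ type: "text", text: describe(error) }] };
    }
  };
}
```

Passing `handleApiError` as `describe` removes the need for a `try`/`catch` block in each tool handler.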

## Shared Utilities

Extract common functionality into reusable functions:

```typescript
// Shared API request function
async function makeApiRequest<T>(
  endpoint: string,
  method: "GET" | "POST" | "PUT" | "DELETE" = "GET",
  data?: any,
  params?: any
): Promise<T> {
  try {
    const response = await axios({
      method,
      url: `${API_BASE_URL}/${endpoint}`,
      data,
      params,
      timeout: 30000,
      headers: {
        "Content-Type": "application/json",
        "Accept": "application/json"
      }
    });
    return response.data;
  } catch (error) {
    throw error;
  }
}
```

## Async/Await Best Practices

Always use async/await for network requests and I/O operations:

```typescript
// Good: Async network request
async function fetchData(resourceId: string): Promise<ResourceData> {
  const response = await axios.get(`${API_URL}/resource/${resourceId}`);
  return response.data;
}

// Bad: Promise chains
function fetchData(resourceId: string): Promise<ResourceData> {
  return axios.get(`${API_URL}/resource/${resourceId}`)
    .then(response => response.data);  // Harder to read and maintain
}
```
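
Awaiting independent requests one at a time serializes them. A minimal sketch of running them concurrently in fixed-size batches; `fetchInBatches` and the default batch size of 5 are assumptions to tune against the API's rate limits:

```typescript
// Hypothetical helper: runs at most `batchSize` requests at a time
async function fetchInBatches<T>(
  ids: string[],
  fetchOne: (id: string) => Promise<T>,
  batchSize = 5  // Assumed default
): Promise<T[]> {
  const results: T[] = [];
  for (let i = 0; i < ids.length; i += batchSize) {
    // Promise.all preserves input order and rejects on the first failure
    const batch = await Promise.all(ids.slice(i, i + batchSize).map((id) => fetchOne(id)));
    results.push(...batch);
  }
  return results;
}
```

For example, `await fetchInBatches(ids, fetchData)` returns the resources in the same order as `ids`.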

## TypeScript Best Practices

1. **Use Strict TypeScript**: Enable strict mode in tsconfig.json
2. **Define Interfaces**: Create clear interface definitions for all data structures
3. **Avoid `any`**: Use proper types or `unknown` instead of `any`
4. **Zod for Runtime Validation**: Use Zod schemas to validate external data
5. **Type Guards**: Create type guard functions for complex type checking
6. **Error Handling**: Always use try-catch with proper error type checking
7. **Null Safety**: Use optional chaining (`?.`) and nullish coalescing (`??`)

```typescript
// Good: Type-safe with Zod and interfaces
interface UserResponse {
  id: string;
  name: string;
  email: string;
  team?: string;
  active: boolean;
}

const UserSchema = z.object({
  id: z.string(),
  name: z.string(),
  email: z.string().email(),
  team: z.string().optional(),
  active: z.boolean()
});

type User = z.infer<typeof UserSchema>;

async function getUser(id: string): Promise<User> {
  const data = await apiCall(`/users/${id}`);
  return UserSchema.parse(data);  // Runtime validation
}

// Bad: Using any
async function getUser(id: string): Promise<any> {
  return await apiCall(`/users/${id}`);  // No type safety
}
```
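
Type guards and null safety (items 5 and 7) work together when narrowing an `unknown` value. A minimal sketch, assuming a hypothetical `ApiErrorBody` shape for an API's error payload:

```typescript
// Hypothetical error payload
interface ApiErrorBody {
  message: string;
  code?: number;
}

// Type guard: narrows `unknown` to ApiErrorBody after checking each field
function isApiErrorBody(value: unknown): value is ApiErrorBody {
  if (typeof value !== "object" || value === null) return false;
  const record = value as Record<string, unknown>;
  return typeof record.message === "string" &&
    (record.code === undefined || typeof record.code === "number");
}

function describeErrorBody(body: unknown): string {
  if (!isApiErrorBody(body)) return "Unknown error";

  // `??` keeps a code of 0, which `||` would discard
  return `${body.message} (code ${body.code ?? "n/a"})`;
}

console.log(describeErrorBody({ message: "Not found", code: 404 }));  // Not found (code 404)
```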

## Package Configuration

### package.json

```json
{
  "name": "{service}-mcp-server",
  "version": "1.0.0",
  "description": "MCP server for {Service} API integration",
  "type": "module",
  "main": "dist/index.js",
  "scripts": {
    "start": "node dist/index.js",
    "dev": "tsx watch src/index.ts",
    "build": "tsc",
    "clean": "rm -rf dist"
  },
  "engines": {
    "node": ">=18"
  },
  "dependencies": {
    "@modelcontextprotocol/sdk": "^1.6.1",
    "axios": "^1.7.9",
    "express": "^5.0.1",
    "zod": "^3.23.8"
  },
  "devDependencies": {
    "@types/express": "^5.0.0",
    "@types/node": "^22.10.0",
    "tsx": "^4.19.2",
    "typescript": "^5.7.2"
  }
}
```

### tsconfig.json

```json
{
  "compilerOptions": {
    "target": "ES2022",
    "module": "Node16",
    "moduleResolution": "Node16",
    "lib": ["ES2022"],
    "outDir": "./dist",
    "rootDir": "./src",
    "strict": true,
    "esModuleInterop": true,
    "skipLibCheck": true,
    "forceConsistentCasingInFileNames": true,
    "declaration": true,
    "declarationMap": true,
    "sourceMap": true,
    "allowSyntheticDefaultImports": true
  },
  "include": ["src/**/*"],
  "exclude": ["node_modules", "dist"]
}
```

## Complete Example

```typescript
#!/usr/bin/env node
/**
 * MCP Server for Example Service.
 *
 * This server provides tools to interact with Example API, including user search,
 * project management, and data export capabilities.
 */

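import { McpServer } from "@modelcontextprotocol/sdk/server/mcp.js";
import { StdioServerTransport } from "@modelcontextprotocol/sdk/server/stdio.js";
import { StreamableHTTPServerTransport } from "@modelcontextprotocol/sdk/server/streamableHttp.js";
import express from "express";
import { z } from "zod";
import axios, { AxiosError } from "axios";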

// Constants
const API_BASE_URL = "https://api.example.com/v1";
const CHARACTER_LIMIT = 25000;

// Enums
enum ResponseFormat {
  MARKDOWN = "markdown",
  JSON = "json"
}

// Zod schemas
const UserSearchInputSchema = z.object({
  query: z.string()
    .min(2, "Query must be at least 2 characters")
    .max(200, "Query must not exceed 200 characters")
    .describe("Search string to match against names/emails"),
  limit: z.number()
    .int()
    .min(1)
    .max(100)
    .default(20)
    .describe("Maximum results to return"),
  offset: z.number()
    .int()
    .min(0)
    .default(0)
    .describe("Number of results to skip for pagination"),
  response_format: z.nativeEnum(ResponseFormat)
    .default(ResponseFormat.MARKDOWN)
    .describe("Output format: 'markdown' for human-readable or 'json' for machine-readable")
}).strict();

type UserSearchInput = z.infer<typeof UserSearchInputSchema>;

// Shared utility functions
async function makeApiRequest<T>(
  endpoint: string,
  method: "GET" | "POST" | "PUT" | "DELETE" = "GET",
  data?: any,
  params?: any
): Promise<T> {
  try {
    const response = await axios({
      method,
      url: `${API_BASE_URL}/${endpoint}`,
      data,
      params,
      timeout: 30000,
      headers: {
        "Content-Type": "application/json",
        "Accept": "application/json"
      }
    });
    return response.data;
  } catch (error) {
    throw error;
  }
}

function handleApiError(error: unknown): string {
  if (error instanceof AxiosError) {
    if (error.response) {
      switch (error.response.status) {
        case 404:
          return "Error: Resource not found. Please check the ID is correct.";
        case 403:
          return "Error: Permission denied. You don't have access to this resource.";
        case 429:
          return "Error: Rate limit exceeded. Please wait before making more requests.";
        default:
          return `Error: API request failed with status ${error.response.status}`;
      }
    } else if (error.code === "ECONNABORTED") {
      return "Error: Request timed out. Please try again.";
    }
  }
  return `Error: Unexpected error occurred: ${error instanceof Error ? error.message : String(error)}`;
}

// Create MCP server instance
const server = new McpServer({
  name: "example-mcp",
  version: "1.0.0"
});

// Register tools
server.registerTool(
  "example_search_users",
  {
    title: "Search Example Users",
    description: `[Full description as shown above]`,
    inputSchema: UserSearchInputSchema,
    annotations: {
      readOnlyHint: true,
      destructiveHint: false,
      idempotentHint: true,
      openWorldHint: true
    }
  },
  async (params: UserSearchInput) => {
    // Implementation as shown above
  }
);

// Main function
// For stdio (local):
async function runStdio() {
  if (!process.env.EXAMPLE_API_KEY) {
    console.error("ERROR: EXAMPLE_API_KEY environment variable is required");
    process.exit(1);
  }

  const transport = new StdioServerTransport();
  await server.connect(transport);
  console.error("MCP server running via stdio");
}

// For streamable HTTP (remote):
async function runHTTP() {
  if (!process.env.EXAMPLE_API_KEY) {
    console.error("ERROR: EXAMPLE_API_KEY environment variable is required");
    process.exit(1);
  }

  const app = express();
  app.use(express.json());

  app.post('/mcp', async (req, res) => {
    const transport = new StreamableHTTPServerTransport({
      sessionIdGenerator: undefined,
      enableJsonResponse: true
    });
    res.on('close', () => transport.close());
    await server.connect(transport);
    await transport.handleRequest(req, res, req.body);
  });

  const port = parseInt(process.env.PORT || '3000');
  app.listen(port, () => {
    console.error(`MCP server running on http://localhost:${port}/mcp`);
  });
}

// Choose transport based on environment
const transport = process.env.TRANSPORT || 'stdio';
if (transport === 'http') {
  runHTTP().catch(error => {
    console.error("Server error:", error);
    process.exit(1);
  });
} else {
  runStdio().catch(error => {
    console.error("Server error:", error);
    process.exit(1);
  });
}
```

---

## Advanced MCP Features

### Resource Registration

Expose data as resources for efficient, URI-based access:

```typescript
import { ResourceTemplate } from "@modelcontextprotocol/sdk/types.js";

// Register a resource with URI template
server.registerResource(
  {
    uri: "file://documents/{name}",
    name: "Document Resource",
    description: "Access documents by name",
    mimeType: "text/plain"
  },
  async (uri: string) => {
    // Extract parameter from URI
    const match = uri.match(/^file:\/\/documents\/(.+)$/);
    if (!match) {
      throw new Error("Invalid URI format");
    }

    const documentName = match[1];
    const content = await loadDocument(documentName);

    return {
      contents: [{
        uri,
        mimeType: "text/plain",
        text: content
      }]
    };
  }
);

// List available resources dynamically
server.registerResourceList(async () => {
  const documents = await getAvailableDocuments();
  return {
    resources: documents.map(doc => ({
      uri: `file://documents/${doc.name}`,
      name: doc.name,
      mimeType: "text/plain",
      description: doc.description
    }))
  };
});
```
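
The document name comes from the client's URI, so it should be validated before it reaches `loadDocument`. A minimal sketch, assuming documents are plain file names in one directory; `requireSafeName` and its allowed character set are assumptions:

```typescript
// Hypothetical helper: allow-list check for a client-supplied document name
function requireSafeName(documentName: string): string {
  // Must start with a letter or digit; excludes slashes, backslashes, and "%"
  if (!/^[A-Za-z0-9][A-Za-z0-9._-]*$/.test(documentName)) {
    throw new Error(`Invalid document name: ${documentName}`);
  }
  return documentName;
}

console.log(requireSafeName("report-2.txt"));  // report-2.txt
```

Calling `loadDocument(requireSafeName(documentName))` rejects path traversal attempts such as `../secrets`.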

**When to use Resources vs Tools:**
- **Resources**: For data access with simple URI-based parameters
- **Tools**: For complex operations requiring validation and business logic
- **Resources**: When data is relatively static or template-based
- **Tools**: When operations have side effects or complex workflows

### Transport Options

The TypeScript SDK supports two main transport mechanisms:

#### Streamable HTTP (Recommended for Remote Servers)

```typescript
import { StreamableHTTPServerTransport } from "@modelcontextprotocol/sdk/server/streamableHttp.js";
import express from "express";

const app = express();
app.use(express.json());

app.post('/mcp', async (req, res) => {
  // Create new transport for each request (stateless, prevents request ID collisions)
  const transport = new StreamableHTTPServerTransport({
    sessionIdGenerator: undefined,
    enableJsonResponse: true
  });

  res.on('close', () => transport.close());

  await server.connect(transport);
  await transport.handleRequest(req, res, req.body);
});

app.listen(3000);
```

#### stdio (For Local Integrations)

```typescript
import { StdioServerTransport } from "@modelcontextprotocol/sdk/server/stdio.js";

const transport = new StdioServerTransport();
await server.connect(transport);
```

**Transport selection:**
- **Streamable HTTP**: Web services, remote access, multiple clients
- **stdio**: Command-line tools, local development, subprocess integration
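
With stdio, stdout carries the protocol messages, so a stray `console.log` corrupts the stream. A minimal sketch of routing all diagnostics to stderr; `formatLog` and `logMessage` are hypothetical helpers:

```typescript
type LogLevel = "info" | "error";

// Hypothetical helper: builds the log line
function formatLog(level: LogLevel, message: string): string {
  return `[${level.toUpperCase()}] ${message}`;
}

// console.error writes to stderr in Node, leaving stdout free for MCP messages
function logMessage(level: LogLevel, message: string): void {
  console.error(formatLog(level, message));
}

logMessage("info", "MCP server running via stdio");
```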

### Notification Support

Notify clients when server state changes:

```typescript
// Notify when tools list changes
server.notification({
  method: "notifications/tools/list_changed"
});

// Notify when resources change
server.notification({
  method: "notifications/resources/list_changed"
});
```

Use notifications sparingly - only when server capabilities genuinely change.
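
When the list depends on external data that the server polls, comparing snapshots avoids redundant notifications. A minimal sketch, where `createChangeNotifier` is a hypothetical helper and names are assumed to identify entries:

```typescript
// Hypothetical helper: calls `notify` only when the set of names changes
function createChangeNotifier(notify: () => void): (names: string[]) => boolean {
  let previous: string | undefined;

  return (names) => {
    // Sort a copy so that ordering differences do not count as changes
    const current = JSON.stringify([...names].sort());

    // The first call only records the baseline
    const changed = previous !== undefined && current !== previous;
    previous = current;

    if (changed) notify();
    return changed;
  };
}
```

For resources, `notify` could be `() => server.notification({ method: "notifications/resources/list_changed" })`.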

---

## Code Best Practices

### Code Composability and Reusability

Your implementation MUST prioritize composability and code reuse:

1. **Extract Common Functionality**:
   - Create reusable helper functions for operations used across multiple tools
   - Build shared API clients for HTTP requests instead of duplicating code
   - Centralize error handling logic in utility functions
   - Extract business logic into dedicated functions that can be composed
   - Extract shared markdown or JSON field selection & formatting functionality

2. **Avoid Duplication**:
   - NEVER copy-paste similar code between tools
   - If you find yourself writing similar logic twice, extract it into a function
   - Common operations like pagination, filtering, field selection, and formatting should be shared
   - Authentication/authorization logic should be centralized
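
Field selection and formatting are typical candidates for extraction. A minimal sketch of two small functions that compose; `pickFields` and `toMarkdownList` are hypothetical names:

```typescript
// Hypothetical helper: copies only the requested keys, preserving their types
function pickFields<T extends object, K extends keyof T>(
  item: T,
  keys: readonly K[]
): Pick<T, K> {
  const picked = {} as Pick<T, K>;
  for (const key of keys) picked[key] = item[key];
  return picked;
}

// Hypothetical helper: renders each field as a markdown bullet
function toMarkdownList(fields: object): string {
  return Object.entries(fields)
    .map(([key, value]) => `- **${key}**: ${String(value)}`)
    .join("\n");
}

const member = { id: "U1", name: "Ada", email: "ada@example.com" };
console.log(toMarkdownList(pickFields(member, ["name", "email"])));
```

The same `pickFields` result can be passed to `JSON.stringify`, so both response formats share one selection step.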

## Building and Running

Always build your TypeScript code before running:

```bash
# Build the project
npm run build

# Run the server
npm start

# Development with auto-reload
npm run dev
```

The implementation is not finished until `npm run build` succeeds.

## Quality Checklist

Before finalizing your Node/TypeScript MCP server implementation, ensure:

### Strategic Design
- [ ] Tools enable complete workflows, not just API endpoint wrappers
- [ ] Tool names reflect natural task subdivisions
- [ ] Response formats optimize for agent context efficiency
- [ ] Human-readable identifiers used where appropriate
- [ ] Error messages guide agents toward correct usage

### Implementation Quality
- [ ] FOCUSED IMPLEMENTATION: Most important and valuable tools implemented
- [ ] All tools registered using `registerTool` with complete configuration
- [ ] All tools include `title`, `description`, `inputSchema`, and `annotations`
- [ ] Annotations correctly set (readOnlyHint, destructiveHint, idempotentHint, openWorldHint)
- [ ] All tools use Zod schemas for runtime input validation with `.strict()` enforcement
- [ ] All Zod schemas have proper constraints and descriptive error messages
- [ ] All tools have comprehensive descriptions with explicit input/output types
- [ ] Descriptions include return value examples and complete schema documentation
- [ ] Error messages are clear, actionable, and educational

### TypeScript Quality
- [ ] TypeScript interfaces are defined for all data structures
- [ ] Strict TypeScript is enabled in tsconfig.json
- [ ] No use of `any` type - use `unknown` or proper types instead
- [ ] All async functions have explicit `Promise<T>` return types
- [ ] Error handling uses proper type guards (e.g., `axios.isAxiosError`, `z.ZodError`)

### Advanced Features (where applicable)
- [ ] Resources registered for appropriate data endpoints
- [ ] Appropriate transport configured (stdio or streamable HTTP)
- [ ] Notifications implemented for dynamic server capabilities
- [ ] Type-safe with SDK interfaces

### Project Configuration
- [ ] package.json includes all necessary dependencies
- [ ] Build script produces working JavaScript in dist/ directory
- [ ] Main entry point is properly configured as dist/index.js
- [ ] Server name follows format: `{service}-mcp-server`
- [ ] tsconfig.json properly configured with strict mode

### Code Quality
- [ ] Pagination is properly implemented where applicable
- [ ] Large responses check CHARACTER_LIMIT constant and truncate with clear messages
- [ ] Filtering options are provided for potentially large result sets
- [ ] All network operations handle timeouts and connection errors gracefully
- [ ] Common functionality is extracted into reusable functions
- [ ] Return types are consistent across similar operations

### Testing and Build
- [ ] `npm run build` completes successfully without errors
- [ ] dist/index.js created and executable
- [ ] Server runs: `node dist/index.js --help`
- [ ] All imports resolve correctly
- [ ] Sample tool calls work as expected