# Node/TypeScript MCP Server Implementation Guide (SDK v2)

This guide covers building MCP servers with **v2 of the MCP TypeScript SDK** (`@modelcontextprotocol/server`), the current stable release. If the project already depends on the v1 package `@modelcontextprotocol/sdk`, use the [v1 guide](./node_mcp_server.md) or migrate first (see [Migrating a v1 Server](#migrating-a-v1-server)).

Code patterns are adapted from the [MCP TypeScript SDK examples](https://github.com/modelcontextprotocol/typescript-sdk/tree/main/examples). The full v2 documentation index is `https://ts.sdk.modelcontextprotocol.io/v2/llms.txt`; every page is also served as markdown at its `.md` URL.

---

## Quick Reference

### Install

```bash
npm install @modelcontextprotocol/server zod
npm install @modelcontextprotocol/express @modelcontextprotocol/node express   # Streamable HTTP only
npm install -D @modelcontextprotocol/client typescript tsx @types/node @types/express
```

### A Server in One Screen

```typescript
import { McpServer } from "@modelcontextprotocol/server";
import { serveStdio } from "@modelcontextprotocol/server/stdio";
import * as z from "zod/v4";

function createServer(): McpServer {
  const server = new McpServer({ name: "example-mcp-server", version: "1.0.0" });

  server.registerTool(
    "example_greet",
    {
      title: "Greet",
      description: "Greet someone by name",
      inputSchema: z.object({ name: z.string().describe("Who to greet") }),
      annotations: { readOnlyHint: true }
    },
    async ({ name }) => ({ content: [{ type: "text", text: `Hello, ${name}!` }] })
  );

  return server;
}

serveStdio(createServer);
console.error("example-mcp-server running on stdio"); // stderr: stdout carries the protocol
```

### v1 → v2 at a Glance

Most published examples and training data show v1 code. Translate it before use:

| v1 (`@modelcontextprotocol/sdk`) | v2 |
|---|---|
| `import ... from "@modelcontextprotocol/sdk/server/mcp.js"` | `import ... from "@modelcontextprotocol/server"` |
| `import ... from "@modelcontextprotocol/sdk/server/stdio.js"` | `import ... from "@modelcontextprotocol/server/stdio"` |
| `zod ^3`, `import { z } from "zod"` | `zod ^4.2.0`, `import * as z from "zod/v4"` |
| `inputSchema: { q: z.string() }` (raw shape) | `inputSchema: z.object({ q: z.string() })` |
| `server.tool(...)`, `server.resource(...)`, `server.prompt(...)` | Removed: use `registerTool`, `registerResource`, `registerPrompt` |
| `new StdioServerTransport()` + `server.connect(transport)` | `serveStdio(createServer)` (`StdioServerTransport` from `@modelcontextprotocol/server/stdio` also still works) |
| Per-request `StreamableHTTPServerTransport` + `express.json()` | `createMcpHandler(createServer)` + `createMcpExpressApp()` + `toNodeHandler()` |
| Handler `extra.signal`, `extra.authInfo` | Handler `ctx.mcpReq.signal`, `ctx.http?.authInfo` |
| `McpError`, `ErrorCode` | `ProtocolError`, `ProtocolErrorCode` |
| Node.js 18+ | Node.js 20+ |

In a v2 server, do not use:

- Imports from `@modelcontextprotocol/sdk/...`
- Raw-shape schemas
- Zod 3 or `zod/v3`
- Hand-wired `StreamableHTTPServerTransport` instances
- A shared `McpServer` instance returned from the factory (one created at module scope and reused across HTTP requests)

---

## Project Setup

```
{service}-mcp-server/
├── package.json
├── tsconfig.json
├── README.md
├── src/
│   ├── index.ts          # createServer() factory and transport selection
│   ├── api.ts            # Upstream API client and error messages
│   ├── tools/            # One registerXxxTools(server) function per domain
│   └── constants.ts      # API_BASE_URL, CHARACTER_LIMIT
├── scripts/
│   └── smoke.ts          # Self-check client (see Verify Your Server)
└── dist/                 # Build output (entry point: dist/index.js)
```

Name the package and server `{service}-mcp-server` (lowercase, hyphens, no version numbers), e.g. `github-mcp-server`, `jira-mcp-server`.

### package.json

```json
{
  "name": "{service}-mcp-server",
  "version": "1.0.0",
  "description": "MCP server for the {Service} API",
  "type": "module",
  "bin": { "{service}-mcp-server": "dist/index.js" },
  "files": ["dist"],
  "scripts": {
    "build": "tsc",
    "start": "node dist/index.js",
    "dev": "tsx watch src/index.ts",
    "smoke": "tsx scripts/smoke.ts"
  },
  "engines": { "node": ">=20.3" },
  "dependencies": {
    "@modelcontextprotocol/express": "^2.0.2",
    "@modelcontextprotocol/node": "^2.1.1",
    "@modelcontextprotocol/server": "^2.3.1",
    "express": "^5.1.0",
    "zod": "^4.2.0"
  },
  "devDependencies": {
    "@modelcontextprotocol/client": "^2.3.1",
    "@types/express": "^5.0.0",
    "@types/node": "^24.0.0",
    "tsx": "^4.19.2",
    "typescript": "^5.9.3"
  }
}
```

- The `bin` entry and the `#!/usr/bin/env node` line at the top of `src/index.ts` let hosts launch the server with `npx -y {service}-mcp-server`
- A stdio-only server can drop `express`, `@types/express`, and the two adapter packages
- Keep `zod` at `^4.2.0` or later: v2 does not support Zod 3, and Zod 4.0–4.1 schemas fail to type-check in `registerTool`. If the server runs anyway (`tsx` skips type-checking), the SDK logs a fallback warning and, before 4.1.13, drops `.describe()` text from the advertised schemas

### tsconfig.json

```json
{
  "compilerOptions": {
    "target": "ES2022",
    "module": "Node16",
    "moduleResolution": "Node16",
    "lib": ["ES2022"],
    "outDir": "./dist",
    "rootDir": "./src",
    "strict": true,
    "esModuleInterop": true,
    "skipLibCheck": true,
    "forceConsistentCasingInFileNames": true,
    "declaration": true,
    "sourceMap": true
  },
  "include": ["src/**/*"]
}
```

---

## The Server Factory

Write a `createServer()` function that builds a fresh `McpServer` and registers every tool, resource, and prompt on it. You never call it yourself: the transport entry points do.

- `serveStdio(createServer)` calls it once for the stdio connection
- `createMcpHandler(createServer)` calls it once **per HTTP request**, so the HTTP server keeps no state between requests and scales horizontally as-is
- Register everything inside the factory, never on a shared instance outside it
- Return a new `McpServer` from every call. A factory that returns one shared instance passes manual tests and the self-check script, because they send one request at a time. With a shared instance, a request that arrives while another is being served fails with `-32603` "Internal server error", and the cause goes only to the handler's `onerror` option
- Keep the factory cheap: create API clients, connection pools, caches, and configuration once at module scope and close over them
- Behind `createMcpHandler`, the factory receives the request context: `createMcpHandler(({ authInfo }) => ...)` builds an instance for one authenticated caller
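
Because one-at-a-time requests miss the shared-instance bug, a test can check for it directly. A minimal sketch, assuming `createServer` can be imported without starting a transport; `assertFreshInstances` is a hypothetical helper (not an SDK function), and plain objects stand in for `McpServer`:

```typescript
// Hypothetical test helper: throws when a factory hands out the same object twice
function assertFreshInstances<T extends object>(factory: () => T): void {
  if (factory() === factory()) {
    throw new Error("Factory returned a shared instance; build a new server on every call");
  }
}

// Module scope: created once and closed over by every instance
const userCache = new Map<string, string>();

// Stand-ins for createServer(); a real factory returns an McpServer
const freshFactory = () => ({ userCache }); // New object per call, same cache
const sharedInstance = { userCache };
const sharedFactory = () => sharedInstance; // The bug: one object for every call

assertFreshInstances(freshFactory); // Passes; sharedFactory would throw
```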

One file can serve both transports; the [complete example](#complete-example) picks one from the `TRANSPORT` environment variable.

## Calling the Upstream API

Put the upstream API client at module scope, in one `apiRequest` helper that every tool calls. Node 20+ has `fetch` built in. The core of the [complete example](#complete-example)'s helper:

```typescript
const response = await fetch(url, {
  headers: { Authorization: `Bearer ${API_KEY}`, Accept: "application/json" },
  // Aborts when the client cancels the call, or after 30 seconds
  signal: AbortSignal.any([signal, AbortSignal.timeout(30_000)])
});
if (!response.ok) throw new ApiError(response.status);
```

- Send whatever the API requires (API key, `User-Agent`, version header) here, in one place
- Tool handlers pass `ctx.mcpReq.signal`, so a cancelled call also cancels its upstream request
- Map HTTP statuses and timeouts to messages that say how to recover (`httpErrorMessage` in the complete example): "Rate limit exceeded. Wait a minute before making more requests."
- `ApiError` takes its message from `httpErrorMessage` and keeps the HTTP status, so a caller can treat a 404 differently from a 401 or a 429
- Tool handlers can let these errors propagate: the SDK turns anything a tool handler throws into an `isError: true` result whose text is the error's `message`
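
Keeping the status on the error lets a caller handle one case and let the rest propagate. A minimal sketch, with a simplified `ApiError` and a hypothetical `nullIfNotFound` helper for lookups where a missing record is a normal outcome:

```typescript
// Simplified stand-in for the complete example's ApiError
class ApiError extends Error {
  readonly status: number;

  constructor(status: number) {
    super(`The Example API returned HTTP ${status}.`);
    this.status = status;
  }
}

// Hypothetical helper: a 404 becomes null; every other error is rethrown unchanged
async function nullIfNotFound<T>(request: Promise<T>): Promise<T | null> {
  try {
    return await request;
  } catch (error) {
    if (error instanceof ApiError && error.status === 404) return null;
    throw error;
  }
}
```

Inside a handler, `await nullIfNotFound(apiRequest<unknown>("users/U123", {}, ctx.mcpReq.signal))` yields `null` for a missing user, while a 401 or 429 still reaches the model with its recovery message.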

---

## Designing Tools

### Names and Descriptions

- Use snake_case, action-oriented names with a service prefix: `slack_send_message`, `github_create_issue`, `asana_list_tasks`
- The `description` is what the model reads to decide when and how to call the tool. Say what it does, what it returns, when to use a sibling tool instead, and give one or two example requests. JSDoc comments are not extracted
- Give every tool a `title` (display name), `description`, `inputSchema` (if it takes arguments), and `annotations`
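
The naming rule is easy to check mechanically. A minimal sketch, assuming names use only lowercase letters, digits, and underscores; `followsNamingConvention` is a hypothetical helper, and it checks the shape of a name, not whether it is action-oriented:

```typescript
// Hypothetical check: snake_case with at least two words, starting with the service prefix
function followsNamingConvention(toolName: string, service: string): boolean {
  const snakeCase = /^[a-z][a-z0-9]*(_[a-z0-9]+)+$/;
  return snakeCase.test(toolName) && toolName.startsWith(`${service}_`);
}

followsNamingConvention("github_create_issue", "github"); // true
followsNamingConvention("create_issue", "github"); // false: no service prefix
followsNamingConvention("github_createIssue", "github"); // false: not snake_case
```

One place to run it is the self-check script, over the names that `client.listTools()` returns.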

### Annotations

Annotations are hints for clients, for example to auto-approve read-only tools or to confirm destructive ones. They never change how the SDK runs the tool.

| Annotation | Set to `true` when the tool... |
|---|---|
| `readOnlyHint` | does not modify anything |
| `destructiveHint` | may delete or overwrite data |
| `idempotentHint` | can be repeated with the same arguments with no extra effect |
| `openWorldHint` | talks to an external system (most API tools) |
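
Most API tools fall into a few patterns, so the hints can be written once and reused. A sketch with hypothetical preset names, assuming every tool calls an external API and that repeating a delete has no further effect (check this for your API):

```typescript
type Hints = {
  readOnlyHint: boolean;
  destructiveHint: boolean;
  idempotentHint: boolean;
  openWorldHint: boolean;
};

// Hypothetical presets; pass one as a tool's `annotations`
const READ_HINTS: Hints = { readOnlyHint: true, destructiveHint: false, idempotentHint: true, openWorldHint: true };

// Each call adds a new record, so repeating it has an extra effect
const CREATE_HINTS: Hints = { readOnlyHint: false, destructiveHint: false, idempotentHint: false, openWorldHint: true };

// Assumption: deleting an already-deleted record changes nothing further
const DELETE_HINTS: Hints = { readOnlyHint: false, destructiveHint: true, idempotentHint: true, openWorldHint: true };
```

Setting all four hints explicitly means a client never has to fall back on defaults for an omitted one.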

### Input Schemas

`inputSchema` is a Zod object schema: `z.object({...})`, or `z.strictObject({...})` to reject unknown arguments. From that one schema the SDK derives the JSON Schema clients see, validates arguments before your handler runs, and infers the handler's argument types (no annotation needed).

```typescript
import * as z from "zod/v4";

enum ResponseFormat {
  MARKDOWN = "markdown",
  JSON = "json"
}

const SearchInput = z.strictObject({
  query: z.string().min(2).max(200).describe("Text to match against user names and emails"),
  limit: z.number().int().min(1).max(100).default(20).describe("Maximum number of users to return"),
  offset: z.number().int().min(0).default(0).describe("Number of matches to skip, for pagination"),
  response_format: z.enum(ResponseFormat).default(ResponseFormat.MARKDOWN)
    .describe("'markdown' for readable text, 'json' for structured data")
});
```

- `.describe()` text becomes the argument's JSON Schema `description`, the only documentation the model gets for it
- Fields with `.default()` are optional for the caller and always present in the handler's arguments
- Arguments that fail validation never reach the handler; the client gets an `isError: true` result such as `Input validation error: Invalid arguments for tool example_search_users: query: Too small: expected string to have >=2 characters`
- Zod 4 replaced some v3 APIs: `z.strictObject({...})` instead of `.strict()`, `z.enum(MyTsEnum)` instead of `z.nativeEnum`, and `z.email()` / `z.url()` / `z.uuid()` instead of `z.string().email()` and similar

### Output: Markdown, JSON, and structuredContent

Let the caller choose the format with a `response_format` argument:

- **Markdown** (default): readable text for the model. Headers and lists, human-readable dates, display names with IDs in parentheses, no verbose metadata
- **JSON**: complete data for programmatic use, with consistent field names

When a result includes `structuredContent`, the spec says it SHOULD also include the same data serialized as JSON in a text block. So:

- In JSON mode, return the data as `structuredContent` and its `JSON.stringify` as the text
- In Markdown mode, return only the Markdown text
- Declare `outputSchema` only on tools whose output is always JSON. With an `outputSchema`, every successful result must include matching `structuredContent`, or the SDK replaces it with an output validation error
- The advertised `outputSchema` disallows extra fields, so build `structuredContent` from the schema, e.g. `UserSchema.parse(raw)`, which also validates the upstream data
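
The JSON and Markdown rules above can live in one function that every dual-format tool shares. A minimal sketch; `formatResult` is a hypothetical helper, and `TextResult` is a local type covering only the result fields used here:

```typescript
type OutputFormat = "markdown" | "json";

// Local subset of a tool result, for illustration
type TextResult = {
  content: { type: "text"; text: string }[];
  structuredContent?: Record<string, unknown>;
};

// Hypothetical helper: JSON mode sends the data twice (structured and as text), Markdown mode sends text only
function formatResult<T extends Record<string, unknown>>(
  data: T,
  format: OutputFormat,
  toMarkdown: (data: T) => string
): TextResult {
  if (format === "json") {
    return { content: [{ type: "text", text: JSON.stringify(data, null, 2) }], structuredContent: data };
  }
  return { content: [{ type: "text", text: toMarkdown(data) }] };
}

const team = { id: "T1", name: "Marketing" };
const asMarkdown = formatResult(team, "markdown", t => `## ${t.name} (${t.id})`); // Text: "## Marketing (T1)"
const asJson = formatResult(team, "json", t => t.name); // Text and structuredContent carry the same data
```

A tool that uses this helper should not declare an `outputSchema`, since its Markdown results have no `structuredContent`.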

### Pagination

List and search tools take `limit` and `offset` and return where the next page starts:

```typescript
const nextOffset = offset + users.length;
const hasMore = data.total > nextOffset;
const page = {
  total: data.total,
  count: users.length,
  offset,
  users,
  has_more: hasMore,
  ...(hasMore ? { next_offset: nextOffset } : {})
};
```

In Markdown mode, end the text with how to get more, e.g. `More results: call again with offset=20.`
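
To see the contract from the caller's side, here is a minimal sketch that walks every page. `searchPage` and `collectAll` are hypothetical names, and an in-memory array stands in for the upstream API:

```typescript
type Page<T> = {
  total: number;
  count: number;
  offset: number;
  users: T[];
  has_more: boolean;
  next_offset?: number;
};

// Hypothetical stand-in for the tool: one page of an in-memory list
function searchPage<T>(all: T[], limit: number, offset: number): Page<T> {
  const users = all.slice(offset, offset + limit);
  const nextOffset = offset + users.length;
  const hasMore = all.length > nextOffset;
  return {
    total: all.length,
    count: users.length,
    offset,
    users,
    has_more: hasMore,
    ...(hasMore ? { next_offset: nextOffset } : {})
  };
}

// Hypothetical caller: follows next_offset until a page omits it
function collectAll<T>(fetchPage: (offset: number) => Page<T>): T[] {
  const collected: T[] = [];
  let offset: number | undefined = 0;
  while (offset !== undefined) {
    const page: Page<T> = fetchPage(offset);
    collected.push(...page.users);
    offset = page.next_offset;
  }
  return collected;
}

const ids = ["U1", "U2", "U3", "U4", "U5"];
const everyone = collectAll(offset => searchPage(ids, 2, offset)); // Requests offsets 0, 2, and 4
```

The caller follows `next_offset` rather than adding `limit` itself, so it stays correct when a page holds fewer items than requested.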

### Character Limit

Cap responses with a `CHARACTER_LIMIT` (25,000 characters is a good default). Stay under it by returning **fewer items**, never by cutting text: `next_offset` then points at the first item left out, and the JSON text still matches `structuredContent`. Measure the text the tool sends, not an intermediate value: pretty-printing and the page fields count too.

```typescript
let users = data.users;
let result = render(users);
while (users.length > 1 && result.text.length > CHARACTER_LIMIT) {
  users = users.slice(0, Math.ceil(users.length / 2));
  result = render(users);
}
```

`render(users)` builds the page and its text in the requested format; see the [complete example](#complete-example). The loop stops at one item, so a single item larger than the limit is still returned whole.
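
When several tools need the same cap, the loop can be factored out. A minimal sketch; `fitToLimit` is a hypothetical helper, and the 600-character limit and 99-character rows are made up to keep the arithmetic visible:

```typescript
// Hypothetical helper: halves the item list until the rendered text fits or one item remains
function fitToLimit<T>(
  items: T[],
  render: (items: T[]) => string,
  limit: number
): { items: T[]; text: string } {
  let kept = items;
  let text = render(kept);
  while (kept.length > 1 && text.length > limit) {
    kept = kept.slice(0, Math.ceil(kept.length / 2));
    text = render(kept);
  }
  return { items: kept, text };
}

// 20 rows render to 1,999 characters, 10 rows to 999, and 5 rows to 499
const rows = Array.from({ length: 20 }, () => "x".repeat(99));
const fitted = fitToLimit(rows, items => items.join("\n"), 600); // Keeps 5 rows
```

Halving does not find the largest page that fits (6 rows would be 599 characters), but it needs only a few renders, and the next call picks up whatever was left out.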

### Errors

MCP has two error channels:

- **Tool errors** are tool results with `isError: true`. The model reads them, so the text should say how to recover. A tool handler produces them by returning `isError: true`, or by throwing: the thrown error's `message` becomes the result text
- **Protocol errors** are JSON-RPC error responses handled by the client application; the model never sees them. Resource and prompt callbacks have no `isError` channel, so they throw `ProtocolError` (see [Resources and Prompts](#resources-and-prompts))
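
Returning `isError: true` suits failures the handler detects itself. A minimal sketch; `toolError` and `lookUpUser` are hypothetical names, and `ToolResult` is a local type covering only the fields used here:

```typescript
// Local subset of a tool result, for illustration
type ToolResult = { content: { type: "text"; text: string }[]; isError?: boolean };

// Hypothetical helper: pairs what went wrong with how to recover
function toolError(problem: string, recovery: string): ToolResult {
  return { content: [{ type: "text", text: `${problem} ${recovery}` }], isError: true };
}

// Hypothetical handler body: rejects malformed IDs before any upstream call
function lookUpUser({ user_id }: { user_id: string }): ToolResult {
  if (!/^U\d+$/.test(user_id)) {
    return toolError(`"${user_id}" is not a user ID.`, "Call example_search_users to find IDs, which look like U123.");
  }
  return { content: [{ type: "text", text: `Looking up ${user_id}` }] };
}
```

Taking `recovery` as a required parameter makes it hard to ship an error that gives the model no next step.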

---

## Complete Example

One file, two tools, both transports. `example_search_users` shows pagination, the character limit, and the two output formats; `example_get_user` shows an `outputSchema`.

```typescript
#!/usr/bin/env node
/**
 * MCP server for the Example API.
 * Serves stdio by default, Streamable HTTP when TRANSPORT=http.
 */
import { createMcpExpressApp } from "@modelcontextprotocol/express";
import { toNodeHandler } from "@modelcontextprotocol/node";
import { createMcpHandler, McpServer } from "@modelcontextprotocol/server";
import { serveStdio } from "@modelcontextprotocol/server/stdio";
import * as z from "zod/v4";

const API_BASE_URL = "https://api.example.com/v1";
const API_KEY = process.env.EXAMPLE_API_KEY;
const CHARACTER_LIMIT = 25_000;

if (!API_KEY) {
  console.error("EXAMPLE_API_KEY environment variable is required");
  process.exit(1);
}

// ---- Upstream API client: module scope, shared by every server instance ----

async function apiRequest<T>(
  path: string,
  params: Record<string, string | number>,
  signal: AbortSignal
): Promise<T> {
  const url = new URL(`${API_BASE_URL}/${path}`);
  for (const [key, value] of Object.entries(params)) url.searchParams.set(key, String(value));

  let response: Response;
  try {
    response = await fetch(url, {
      headers: { Authorization: `Bearer ${API_KEY}`, Accept: "application/json" },
      // Aborts when the client cancels the call, or after 30 seconds
      signal: AbortSignal.any([signal, AbortSignal.timeout(30_000)])
    });
  } catch (error) {
    if (error instanceof DOMException && error.name === "TimeoutError") {
      throw new Error("The Example API did not respond within 30 seconds. Try again, or narrow the query.");
    }
    throw error;
  }
  if (!response.ok) throw new ApiError(response.status);
  return (await response.json()) as T;
}

// Thrown errors reach the model as the tool result's text, so say how to recover
function httpErrorMessage(status: number): string {
  switch (status) {
    case 401:
      return "The Example API rejected the API key. Check that EXAMPLE_API_KEY is valid.";
    case 403:
      return "Permission denied: this API key cannot access that resource.";
    case 404:
      return "Not found. Check the ID; example_search_users returns valid user IDs.";
    case 429:
      return "Rate limit exceeded. Wait a minute before making more requests.";
    default:
      return `The Example API returned HTTP ${status}.`;
  }
}

// Keeps the HTTP status so callers can tell a 404 from other failures
class ApiError extends Error {
  constructor(readonly status: number) {
    super(httpErrorMessage(status));
  }
}

// ---- Schemas and formatting ----

enum ResponseFormat {
  MARKDOWN = "markdown",
  JSON = "json"
}

const UserSchema = z.object({
  id: z.string(),
  name: z.string(),
  email: z.string(),
  team: z.string().optional(),
  active: z.boolean()
});

type User = z.infer<typeof UserSchema>;

const UserPageSchema = z.object({
  users: z.array(UserSchema),
  total: z.number()
});

function formatUser(user: User): string {
  const lines = [`## ${user.name} (${user.id})`, `- Email: ${user.email}`];
  if (user.team) lines.push(`- Team: ${user.team}`);
  if (!user.active) lines.push("- Inactive");
  return lines.join("\n");
}

// ---- Server factory: serveStdio calls it per connection, createMcpHandler per HTTP request ----

function createServer(): McpServer {
  const server = new McpServer({ name: "example-mcp-server", version: "1.0.0" });

  server.registerTool(
    "example_search_users",
    {
      title: "Search Users",
      description: `Search Example users by name or email.

Returns one page of matches. When more matches exist, the result says so and gives next_offset; call again with that offset for the next page.

Examples:
  - "Find people on the marketing team" -> query="marketing"
  - "Look up john@acme.com" -> query="john@acme.com"
Use example_get_user instead when you already have a user ID.`,
      inputSchema: z.strictObject({
        query: z.string().min(2).max(200).describe("Text to match against user names and emails"),
        limit: z.number().int().min(1).max(100).default(20).describe("Maximum number of users to return"),
        offset: z.number().int().min(0).default(0).describe("Number of matches to skip, for pagination"),
        response_format: z.enum(ResponseFormat).default(ResponseFormat.MARKDOWN)
          .describe("'markdown' for readable text, 'json' for structured data")
      }),
      annotations: { readOnlyHint: true, destructiveHint: false, idempotentHint: true, openWorldHint: true }
    },
    async ({ query, limit, offset, response_format }, ctx) => {
      const raw = await apiRequest<unknown>("users/search", { q: query, limit, offset }, ctx.mcpReq.signal);
      const data = UserPageSchema.parse(raw); // Validates the upstream data and drops fields outside the schema

      // Builds the page for these users and its text in the requested format
      const render = (users: User[]) => {
        const nextOffset = offset + users.length;
        const hasMore = data.total > nextOffset;
        const page = {
          total: data.total,
          count: users.length,
          offset,
          users,
          has_more: hasMore,
          ...(hasMore ? { next_offset: nextOffset } : {})
        };
        if (response_format === ResponseFormat.JSON) return { page, text: JSON.stringify(page, null, 2) };
        const lines = [`# Users matching '${query}'`, `Showing ${users.length} of ${data.total}.`, ""];
        lines.push(users.map(formatUser).join("\n\n"));
        if (hasMore) lines.push("", `More results: call again with offset=${nextOffset}.`);
        return { page, text: lines.join("\n") };
      };

      // Stay under CHARACTER_LIMIT by returning fewer users; next_offset then points at the first one left out
      let users = data.users;
      let result = render(users);
      while (users.length > 1 && result.text.length > CHARACTER_LIMIT) {
        users = users.slice(0, Math.ceil(users.length / 2));
        result = render(users);
      }

      if (response_format === ResponseFormat.JSON) {
        return { content: [{ type: "text", text: result.text }], structuredContent: result.page };
      }
      if (users.length === 0) {
        return { content: [{ type: "text", text: `No users match '${query}'. Try a shorter or different query.` }] };
      }
      return { content: [{ type: "text", text: result.text }] };
    }
  );

  server.registerTool(
    "example_get_user",
    {
      title: "Get User",
      description: "Get one Example user by ID. Use example_search_users to find IDs.",
      inputSchema: z.strictObject({
        user_id: z.string().min(1).describe("User ID, e.g. 'U123456789'")
      }),
      outputSchema: UserSchema,
      annotations: { readOnlyHint: true, destructiveHint: false, idempotentHint: true, openWorldHint: true }
    },
    async ({ user_id }, ctx) => {
      const raw = await apiRequest<unknown>(`users/${encodeURIComponent(user_id)}`, {}, ctx.mcpReq.signal);
      const user = UserSchema.parse(raw); // Validates the upstream data and drops fields outside the schema
      return {
        content: [{ type: "text", text: JSON.stringify(user, null, 2) }],
        structuredContent: user
      };
    }
  );

  return server;
}

// ---- Transport selection ----

if (process.env.TRANSPORT === "http") {
  const handler = createMcpHandler(createServer);
  const app = createMcpExpressApp(); // express.json() plus Host/Origin checks for localhost
  const nodeHandler = toNodeHandler(handler);
  app.all("/mcp", (req, res) => void nodeHandler(req, res, req.body));

  const port = Number(process.env.PORT ?? 3000);
  app.listen(port, "127.0.0.1", () => {
    console.error(`example-mcp-server listening on http://127.0.0.1:${port}/mcp`);
  });
} else {
  serveStdio(createServer);
  console.error("example-mcp-server running on stdio");
}
```

---

## Serving

### stdio (Local Servers)

`serveStdio(createServer)` reads requests on stdin and writes responses on stdout. Never write to stdout yourself: one `console.log` corrupts the JSON-RPC stream. Log with `console.error`.
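
Dependencies can call `console.log` too. One defensive option, sketched here with a hypothetical `redirectLogsToStderr` helper, is to reroute the console methods that Node sends to stdout:

```typescript
type LogMethods = Pick<Console, "log" | "info" | "debug" | "error">;

// Hypothetical guard: in Node, log, info, and debug write to stdout; error writes to stderr
function redirectLogsToStderr(target: LogMethods): void {
  const toStderr = (...args: unknown[]): void => target.error(...args);
  target.log = toStderr;
  target.info = toStderr;
  target.debug = toStderr;
}
```

Call `redirectLogsToStderr(console)` before `serveStdio`. It does not catch direct `process.stdout.write` calls, or logging that runs while modules are still being imported.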

### Streamable HTTP (Remote Servers)

`createMcpHandler(createServer)` returns a web-standard handler; `toNodeHandler` adapts it to Express:

```typescript
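import { createMcpExpressApp } from "@modelcontextprotocol/express";
import { toNodeHandler } from "@modelcontextprotocol/node";
import { createMcpHandler } from "@modelcontextprotocol/server";

const handler = createMcpHandler(createServer);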
const app = createMcpExpressApp();
const nodeHandler = toNodeHandler(handler);
app.all("/mcp", (req, res) => void nodeHandler(req, res, req.body));
app.listen(3000, "127.0.0.1");
```

- It serves clients on the 2026-07-28 protocol revision and older 2025-era clients from the same factory, with no sessions for either
- `createMcpExpressApp()` installs `express.json()` and validates `Host` and `Origin` headers on localhost binds, which blocks DNS rebinding attacks. When binding all interfaces, name the hosts you serve: `createMcpExpressApp({ host: "0.0.0.0", allowedHosts: ["mcp.example.com"] })`
- Hono and Fastify adapters are `@modelcontextprotocol/hono` and `@modelcontextprotocol/fastify`
- On web-standard runtimes (Cloudflare Workers, Deno, Bun), `export default handler` is the whole mount; put Host/Origin checks in front as described in the [web-standard docs](https://ts.sdk.modelcontextprotocol.io/v2/serving/web-standard.md)
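
A DNS rebinding request reaches your server with the attacker's hostname in `Host`, which is what the check rejects. This sketch shows the idea only, not the SDK's implementation; `isAllowedRequest` is a hypothetical name, and accepting requests without an `Origin` header is an assumption. Prefer the checks in the linked docs for real deployments:

```typescript
// Returns the hostname (no port), or null when the value is not a valid URL
function hostnameOf(value: string): string | null {
  try {
    return new URL(value).hostname;
  } catch {
    return null;
  }
}

// Hypothetical check over the raw Host and Origin header values
function isAllowedRequest(
  hostHeader: string | null,
  originHeader: string | null,
  allowedHosts: readonly string[]
): boolean {
  if (hostHeader === null) return false;
  const host = hostnameOf(`http://${hostHeader}`);
  if (host === null || !allowedHosts.includes(host)) return false;

  // Assumption: requests without Origin come from non-browser clients and are accepted
  if (originHeader === null) return true;
  const originHost = hostnameOf(originHeader);
  return originHost !== null && allowedHosts.includes(originHost);
}

isAllowedRequest("mcp.example.com:443", null, ["mcp.example.com"]); // true
isAllowedRequest("attacker.test", "http://attacker.test", ["mcp.example.com"]); // false
```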

### Authentication

The handler verifies no tokens. For a server exposed beyond localhost, put `requireBearerAuth` in front of the route:

```typescript
import { createMcpExpressApp, requireBearerAuth, type OAuthTokenVerifier } from "@modelcontextprotocol/express";
import { OAuthError, OAuthErrorCode, type AuthInfo } from "@modelcontextprotocol/server";

const serverUrl = new URL("https://mcp.example.com/mcp");

const verifier: OAuthTokenVerifier = {
  async verifyAccessToken(token): Promise<AuthInfo> {
    // Placeholder: replace verifyWithYourAuthServer with JWT verification or token introspection against your authorization server
    const claims = await verifyWithYourAuthServer(token);
    if (!claims) throw new OAuthError(OAuthErrorCode.InvalidToken, "Unknown or expired token");
    return {
      token,
      clientId: claims.clientId,
      scopes: claims.scopes,
      expiresAt: claims.exp, // Required: tokens without an expiry are rejected
      resource: new URL(claims.aud) // Compared with expectedResource below
    };
  }
};

const app = createMcpExpressApp({ host: "0.0.0.0", allowedHosts: ["mcp.example.com"] });
const requireAuth = requireBearerAuth({ verifier, requiredScopes: ["mcp"], expectedResource: serverUrl });
// nodeHandler is toNodeHandler(createMcpHandler(createServer)), as in the Streamable HTTP snippet
app.all("/mcp", requireAuth, (req, res) => void nodeHandler(req, res, req.body));
```

- `expectedResource` accepts only tokens issued for this server, so a token meant for another service is refused
- The verified `AuthInfo` reaches the factory as `createMcpHandler(({ authInfo }) => ...)` and tool handlers as `ctx.http?.authInfo` (undefined on stdio)
- Serving OAuth discovery metadata and per-tool scopes are covered by the [oauth](https://github.com/modelcontextprotocol/typescript-sdk/tree/main/examples/oauth) and [scoped-tools](https://github.com/modelcontextprotocol/typescript-sdk/tree/main/examples/scoped-tools) examples and the [authorization docs](https://ts.sdk.modelcontextprotocol.io/v2/serving/authorization.md)
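
Raw JWT claims rarely match `AuthInfo` field for field: `scope` is a space-separated string and `aud` may be a string or an array. A minimal mapping sketch, assuming the token's signature is already verified and it carries the standard `client_id`, `scope`, `exp`, and `aud` claims; `claimsToAuthInfo` and both types are hypothetical:

```typescript
// Assumed claim names; check what your authorization server actually issues
type AccessTokenClaims = { client_id: string; scope?: string; exp: number; aud: string | string[] };

// Local type with the AuthInfo fields used by the verifier
type VerifiedToken = { token: string; clientId: string; scopes: string[]; expiresAt: number; resource: URL };

// Hypothetical mapping: returns null when this server is not among the token's audiences
function claimsToAuthInfo(token: string, claims: AccessTokenClaims, serverUrl: URL): VerifiedToken | null {
  const audiences = Array.isArray(claims.aud) ? claims.aud : [claims.aud];
  if (!audiences.includes(serverUrl.href)) return null;
  return {
    token,
    clientId: claims.client_id,
    scopes: (claims.scope ?? "").split(" ").filter(scope => scope !== ""),
    expiresAt: claims.exp,
    resource: serverUrl
  };
}
```

In `verifyAccessToken`, treat a `null` result like an unknown token and throw `OAuthError` with `OAuthErrorCode.InvalidToken`.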

**Transport selection:** use stdio for local tools that a host launches as a subprocess, and Streamable HTTP for remote services and servers with multiple clients.

---

## Resources and Prompts

Resources expose read-only data at a URI that the client application reads and attaches as context. Prompts are message templates a user invokes by name. Tools are for anything the model should call, including operations with side effects.

```typescript
import { completable, ProtocolError, ProtocolErrorCode, ResourceNotFoundError, ResourceTemplate } from "@modelcontextprotocol/server";

// A resource at a fixed URI
server.registerResource(
  "example-teams",
  "example://teams",
  { title: "Teams", description: "Every team in the Example workspace", mimeType: "application/json" },
  async (uri, ctx) => {
    const teams = await apiRequest<unknown>("teams", {}, ctx.mcpReq.signal);
    return { contents: [{ uri: uri.href, mimeType: "application/json", text: JSON.stringify(teams) }] };
  }
);

// A URI template: the matched variables arrive as the second argument
server.registerResource(
  "example-user",
  new ResourceTemplate("example://users/{userId}", { list: undefined }),
  { title: "User profile", description: "One Example user by ID", mimeType: "application/json" },
  async (uri, { userId }, ctx) => {
    if (!/^U\d+$/.test(String(userId))) {
      throw new ProtocolError(ProtocolErrorCode.InvalidParams, `User IDs look like U123, got "${userId}"`);
    }
    const user = await apiRequest<unknown>(`users/${userId}`, {}, ctx.mcpReq.signal).catch((error: unknown) => {
      // Only a 404 means the resource is missing; a 401, 429, or timeout keeps its own error
      if (error instanceof ApiError && error.status === 404) throw new ResourceNotFoundError(uri.href);
      throw error;
    });
    return { contents: [{ uri: uri.href, mimeType: "application/json", text: JSON.stringify(user) }] };
  }
);

// A prompt; completable() lets clients autocomplete the argument as the user types
const TEAMS = ["engineering", "marketing", "sales"];

server.registerPrompt(
  "example_team_report",
  {
    title: "Team report",
    description: "Summarize who is on a team",
    argsSchema: z.object({
      team: completable(z.string().describe("Team name"), value => TEAMS.filter(team => team.startsWith(value)))
    })
  },
  async ({ team }) => ({
    messages: [
      {
        role: "user",
        content: { type: "text", text: `Use example_search_users to find everyone on the ${team} team, then summarize the team in a short table.` }
      }
    ]
  })
);
```

- Give a template a `list` callback that returns `{ resources: [...] }` to make its instances appear in `resources/list`; `{ list: undefined }` leaves them readable but unlisted
- If a template variable becomes a filesystem path, resolve it with `realpath` and reject anything outside your root before reading
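
The path check in the last point can be sketched as follows; `resolveInsideRoot` is a hypothetical helper, and it assumes the target must already exist (`realpath` rejects otherwise):

```typescript
import { realpath } from "node:fs/promises";
import { isAbsolute, relative, resolve, sep } from "node:path";

// Hypothetical helper: resolves ".." segments and symlinks, then rejects anything outside root
async function resolveInsideRoot(root: string, requested: string): Promise<string> {
  const realRoot = await realpath(root);
  const realTarget = await realpath(resolve(realRoot, requested));
  const fromRoot = relative(realRoot, realTarget);

  // Outside the root: the relative path climbs up, or is absolute (a different drive on Windows)
  if (fromRoot === ".." || fromRoot.startsWith(`..${sep}`) || isAbsolute(fromRoot)) {
    throw new Error(`"${requested}" is outside the served directory`);
  }
  return realTarget;
}
```

Comparing with `relative` rather than a plain `startsWith(root)` avoids accepting a sibling such as `/srv/data-private` for the root `/srv/data`. In a resource callback, throw a `ProtocolError` in place of the plain `Error`.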

## Notifications

The handles returned by `registerTool`, `registerResource`, and `registerPrompt` send the matching `list_changed` notification when you change them:

```typescript
const exportTool = server.registerTool(
  "example_export_data",
  { description: "Export workspace data (export-enabled plans only)" },
  async () => ({ content: [{ type: "text", text: "Export started" }] })
);
exportTool.disable(); // Sends notifications/tools/list_changed
exportTool.enable(); // Sends it again; update() and remove() send it too
```

Behind `createMcpHandler` each request has its own server instance, so publish changes through the handler instead: `handler.notify.toolsChanged()`, `handler.notify.resourcesChanged()`. Send notifications only when the server's capabilities actually change.
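
One way to skip redundant notifications is to remember the last published tool set and compare against it. A minimal sketch; `createChangeNotifier` is a hypothetical helper, and it assumes tool names alone identify a change:

```typescript
// Hypothetical helper: calls notify only when the set of names differs from the last one seen
function createChangeNotifier(initial: string[], notify: () => void): (current: string[]) => boolean {
  // Sorting makes the comparison independent of order
  const fingerprint = (names: string[]): string => JSON.stringify([...names].sort());
  let last = fingerprint(initial);

  return current => {
    const next = fingerprint(current);
    if (next === last) return false;
    last = next;
    notify();
    return true;
  };
}

let sent = 0;
const publishTools = createChangeNotifier(["example_get_user"], () => { sent += 1; });
publishTools(["example_get_user"]); // false: nothing changed
publishTools(["example_get_user", "example_export_data"]); // true: notify runs once
```

Create the notifier at module scope so it outlives individual requests, and pass `() => void handler.notify.toolsChanged()` as `notify`. If descriptions or schemas can change too, include them in the fingerprint.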

---

## Verify Your Server

Write a self-check script that starts the built server, calls its tools as a client would, and exits non-zero on any failure. Run it after every change, along with `npm run build`; adapt the tool names and assertions to your server.

```typescript
/**
 * Self-check: starts the built server over stdio, calls its tools, and exits non-zero on any failure.
 * Run with: npm run build && npm run smoke
 */
import { strict as assert } from "node:assert";
import { Client } from "@modelcontextprotocol/client";
import { getDefaultEnvironment, StdioClientTransport } from "@modelcontextprotocol/client/stdio";

const client = new Client({ name: "smoke-test", version: "1.0.0" });
await client.connect(
  new StdioClientTransport({
    command: "node",
    args: ["dist/index.js"],
    // The child gets only a safe default environment; pass the server's own variables explicitly
    env: { ...getDefaultEnvironment(), EXAMPLE_API_KEY: process.env.EXAMPLE_API_KEY ?? "" }
  })
);

const { tools } = await client.listTools();
assert.deepEqual(tools.map(tool => tool.name).sort(), ["example_get_user", "example_search_users"]);

const search = await client.callTool({
  name: "example_search_users",
  arguments: { query: "john", limit: 5, response_format: "json" }
});
assert.ok(!search.isError, `search failed: ${JSON.stringify(search.content)}`);
const page = search.structuredContent as { users: { id: string }[]; total: number };
assert.ok(Array.isArray(page.users), "search should return a users array");

if (page.users.length > 0) {
  const user = await client.callTool({ name: "example_get_user", arguments: { user_id: page.users[0].id } });
  assert.ok(!user.isError, `get_user failed: ${JSON.stringify(user.content)}`);
}

// Invalid arguments must come back as a tool error the model can read
const invalid = await client.callTool({ name: "example_search_users", arguments: { query: "j" } });
assert.equal(invalid.isError, true, "a one-character query should be rejected");

await client.close();
console.error("Smoke test passed");
```

- Call read-only tools with realistic arguments; check that one invalid input is rejected
- `StdioClientTransport` gives the child process only a safe default environment (`PATH`, `HOME`, and similar), so pass API keys and other settings in `env`
- For an HTTP server, start it (`TRANSPORT=http npm start`) and connect with `new StreamableHTTPClientTransport(new URL("http://127.0.0.1:3000/mcp"))` from `@modelcontextprotocol/client` instead
- For manual exploration, `npx @modelcontextprotocol/inspector node dist/index.js` opens an interactive UI
- More test patterns, including in-process tests without a subprocess: `https://ts.sdk.modelcontextprotocol.io/v2/testing.md`

---

## More Features

Each linked example is a runnable server and client pair from the SDK repository:

| To... | See |
|---|---|
| Report progress, send log messages, and handle cancellation in long-running tools | [streaming](https://github.com/modelcontextprotocol/typescript-sdk/tree/main/examples/streaming) |
| Ask the user for input mid-call (elicitation) | [elicitation](https://github.com/modelcontextprotocol/typescript-sdk/tree/main/examples/elicitation) |
| Notify subscribed clients when resources change | [subscriptions](https://github.com/modelcontextprotocol/typescript-sdk/tree/main/examples/subscriptions) |
| Add OAuth login (authorization code flow) | [oauth](https://github.com/modelcontextprotocol/typescript-sdk/tree/main/examples/oauth) |
| Accept machine-to-machine OAuth (client credentials) | [oauth-client-credentials](https://github.com/modelcontextprotocol/typescript-sdk/tree/main/examples/oauth-client-credentials) |
| Require different scopes for different tools | [scoped-tools](https://github.com/modelcontextprotocol/typescript-sdk/tree/main/examples/scoped-tools) |
| Serve on Hono or another web-standard runtime | [hono](https://github.com/modelcontextprotocol/typescript-sdk/tree/main/examples/hono), [bearer-auth-web](https://github.com/modelcontextprotocol/typescript-sdk/tree/main/examples/bearer-auth-web) |
| Run sessionful 2025-era HTTP deployments | [standalone-get](https://github.com/modelcontextprotocol/typescript-sdk/tree/main/examples/standalone-get), [sse-polling](https://github.com/modelcontextprotocol/typescript-sdk/tree/main/examples/sse-polling) |
| See every server feature in one reference server | [todos-server](https://github.com/modelcontextprotocol/typescript-sdk/tree/main/examples/todos-server) |

---

## Migrating a v1 Server

To move an existing `@modelcontextprotocol/sdk` server to v2, run the official codemod at the package root, then fix what it marks:

```bash
npx @modelcontextprotocol/codemod@latest v1-to-v2 .
grep -rn '@mcp-codemod-error' .   # Spots the codemod could not rewrite safely
npx tsc --noEmit
```

The codemod rewrites imports, `package.json`, registration calls, and handler context access. Check that `zod` ends up at `^4.2.0` or later, then run your formatter and tests. The full guide is at `https://ts.sdk.modelcontextprotocol.io/v2/migration/upgrade-to-v2.md`.

---

## Quality Checklist

### Tool Design
- [ ] Tools enable complete workflows, not just API endpoint wrappers
- [ ] Tool names are snake_case with a service prefix
- [ ] Every tool has a `title`, a `description` that says when to use it, and correct `annotations`
- [ ] Inputs are Zod object schemas with constraints and `.describe()` text; `z.strictObject` where unknown arguments should be rejected
- [ ] List and search tools paginate with `limit` / `offset` and return `next_offset`
- [ ] Responses stay under `CHARACTER_LIMIT` by returning fewer items
- [ ] Results with `structuredContent` also include that data serialized as JSON text; `outputSchema` only on always-JSON tools
- [ ] Error messages say what went wrong and how to recover

### Implementation
- [ ] `createServer()` returns a new `McpServer` on every call, with everything registered inside it; shared clients live at module scope
- [ ] Upstream requests pass `ctx.mcpReq.signal` and have a timeout
- [ ] Strict TypeScript; no `any`; upstream data validated where it feeds `structuredContent`
- [ ] Nothing writes to stdout in a stdio server
- [ ] HTTP servers keep Host/Origin validation, and add bearer auth when exposed beyond localhost

### Project
- [ ] `package.json` depends on `@modelcontextprotocol/server` (not `@modelcontextprotocol/sdk`) and `zod` `^4.2.0` or later
- [ ] No imports from `@modelcontextprotocol/sdk/...` or `zod/v3`
- [ ] `bin` points at `dist/index.js`, and `src/index.ts` starts with `#!/usr/bin/env node`

### Verification
- [ ] `npm run build` completes without errors
- [ ] The self-check script passes against the built server
