# Python MCP Server Implementation Guide

## Overview

This document provides Python-specific best practices and examples for implementing MCP servers using the MCP Python SDK. It covers server setup, tool registration patterns, input validation with Pydantic, error handling, and complete working examples.

---

## Quick Reference

### Key Imports
```python
from mcp.server.fastmcp import FastMCP
from pydantic import BaseModel, Field, field_validator, ConfigDict
from typing import Optional, List, Dict, Any
from enum import Enum
import httpx
```

### Server Initialization
```python
mcp = FastMCP("service_mcp")
```

### Tool Registration Pattern
```python
@mcp.tool(name="tool_name", annotations={...})
async def tool_function(params: InputModel) -> str:
    # Implementation
    pass
```

---

## MCP Python SDK and FastMCP

The official MCP Python SDK includes FastMCP, a high-level framework for building MCP servers. FastMCP provides:
- Automatic `description` and `inputSchema` generation from function signatures and docstrings
- Pydantic model integration for input validation
- Decorator-based tool registration with `@mcp.tool`
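
To preview roughly what a client will see, you can ask Pydantic for a model's JSON Schema directly. This is a minimal sketch using a hypothetical `SearchInput` model; FastMCP's final `inputSchema` may wrap this output (for example, under the name of the tool's `params` argument).

```python
from pydantic import BaseModel, Field

# Hypothetical input model, used only to inspect the generated schema
class SearchInput(BaseModel):
    query: str = Field(..., description="Search text", min_length=2)
    limit: int = Field(default=20, description="Maximum results", ge=1, le=100)

schema = SearchInput.model_json_schema()

# Fields without a default are required
print(schema["required"])  # ['query']

# Field() constraints become JSON Schema keywords such as minLength and maximum
print(schema["properties"]["limit"]["maximum"])  # 100
```

Because descriptions and constraints flow into the schema, they are what the agent reads when deciding how to call the tool.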

**For complete SDK documentation, use WebFetch to load:**
`https://raw.githubusercontent.com/modelcontextprotocol/python-sdk/main/README.md`

## Server Naming Convention

Python MCP servers must follow this naming pattern:
- **Format**: `{service}_mcp` (lowercase with underscores)
- **Examples**: `github_mcp`, `jira_mcp`, `stripe_mcp`

The name should be:
- General (not tied to specific features)
- Descriptive of the service/API being integrated
- Easy to infer from the task description
- Without version numbers or dates
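
The mechanical parts of this convention can be checked in code. The helper below is a hypothetical sketch (not part of the SDK) that assumes a segment like `v2` or `2024` signals a version or date.

```python
import re

def is_valid_server_name(name: str) -> bool:
    '''Hypothetical check for the {service}_mcp naming convention.'''
    # Lowercase words joined by underscores, ending in "_mcp"
    if not re.fullmatch(r"[a-z0-9]+(?:_[a-z0-9]+)*_mcp", name):
        return False
    # Assumption: segments like "v2" or "2024" are versions or dates
    return not any(re.fullmatch(r"v?\d+", part) for part in name.split("_"))

print(is_valid_server_name("github_mcp"))     # True
print(is_valid_server_name("github_v2_mcp"))  # False
```

Whether a name is general and descriptive still requires judgment.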

## Tool Implementation

### Tool Naming

Use clear, action-oriented tool names in snake_case (e.g., "search_users", "create_project", "get_channel_info").

**Avoid Naming Conflicts**: Include the service context to prevent overlaps:
- Use "slack_send_message" instead of just "send_message"
- Use "github_create_issue" instead of just "create_issue"
- Use "asana_list_tasks" instead of just "list_tasks"
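
One way to keep prefixes consistent is to build names from the service and the action. `make_tool_name` below is a hypothetical helper, sketched under the assumption that both inputs are ASCII words.

```python
import re

def make_tool_name(service: str, action: str) -> str:
    '''Hypothetical helper: build a service-prefixed snake_case tool name.'''
    # Keep only alphanumeric runs, then join them with underscores
    words = re.findall(r"[a-z0-9]+", f"{service} {action}".lower())
    return "_".join(words)

print(make_tool_name("Slack", "send message"))  # slack_send_message
```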

### Tool Structure with FastMCP

Tools are defined using the `@mcp.tool` decorator with Pydantic models for input validation:

```python
from typing import List, Optional
from pydantic import BaseModel, Field, ConfigDict
from mcp.server.fastmcp import FastMCP

# Initialize the MCP server
mcp = FastMCP("example_mcp")

# Define Pydantic model for input validation
class ServiceToolInput(BaseModel):
    '''Input model for service tool operation.'''
    model_config = ConfigDict(
        str_strip_whitespace=True,  # Auto-strip whitespace from strings
        validate_assignment=True,    # Validate on assignment
        extra='forbid'              # Forbid extra fields
    )

    param1: str = Field(..., description="First parameter description (e.g., 'user123', 'project-abc')", min_length=1, max_length=100)
    param2: Optional[int] = Field(default=None, description="Optional integer parameter with constraints", ge=0, le=1000)
    tags: Optional[List[str]] = Field(default_factory=list, description="List of tags to apply", max_items=10)

@mcp.tool(
    name="service_tool_name",
    annotations={
        "title": "Human-Readable Tool Title",
        "readOnlyHint": True,     # Tool does not modify environment
        "destructiveHint": False,  # Tool does not perform destructive operations
        "idempotentHint": True,    # Repeated calls have no additional effect
        "openWorldHint": False     # Tool does not interact with external entities
    }
)
async def service_tool_name(params: ServiceToolInput) -> str:
    '''Tool description automatically becomes the 'description' field.

    This tool performs a specific operation on the service. It validates all inputs
    using the ServiceToolInput Pydantic model before processing.

    Args:
        params (ServiceToolInput): Validated input parameters containing:
            - param1 (str): First parameter description
            - param2 (Optional[int]): Optional parameter with default
            - tags (Optional[List[str]]): List of tags

    Returns:
        str: JSON-formatted response containing operation results
    '''
    # Implementation here
    pass
```

## Pydantic v2 Key Features

- Use `model_config` instead of nested `Config` class
- Use `field_validator` instead of deprecated `validator`
- Use `model_dump()` instead of deprecated `dict()`
- Validators require `@classmethod` decorator
- Type hints are required for validator methods

```python
from pydantic import BaseModel, Field, field_validator, ConfigDict

class CreateUserInput(BaseModel):
    model_config = ConfigDict(
        str_strip_whitespace=True,
        validate_assignment=True
    )

    name: str = Field(..., description="User's full name", min_length=1, max_length=100)
    email: str = Field(..., description="User's email address", pattern=r'^[\w\.-]+@[\w\.-]+\.\w+$')
    age: int = Field(..., description="User's age", ge=0, le=150)

    @field_validator('email')
    @classmethod
    def validate_email(cls, v: str) -> str:
        if not v.strip():
            raise ValueError("Email cannot be empty")
        return v.lower()
```
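
The sketch below shows these pieces working together on a hypothetical `InviteInput` model: whitespace stripping, a validator, `model_dump()`, and the error raised when `extra='forbid'` rejects an unknown field.

```python
from pydantic import BaseModel, ConfigDict, Field, ValidationError, field_validator

# Hypothetical model for illustration
class InviteInput(BaseModel):
    model_config = ConfigDict(str_strip_whitespace=True, extra='forbid')

    email: str = Field(..., description="Address to invite", min_length=3)

    @field_validator('email')
    @classmethod
    def lowercase_email(cls, v: str) -> str:
        return v.lower()

# Whitespace is stripped first, then the validator lowercases the value
payload = InviteInput(email="  Ada@Example.com ").model_dump()
print(payload)  # {'email': 'ada@example.com'}

error_type = None
try:
    InviteInput(email="ada@example.com", role="admin")  # "role" is not a field
except ValidationError as e:
    error_type = e.errors()[0]["type"]
print(error_type)  # extra_forbidden
```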

## Response Format Options

Support multiple output formats for flexibility:

```python
from enum import Enum
from pydantic import BaseModel, Field

class ResponseFormat(str, Enum):
    '''Output format for tool responses.'''
    MARKDOWN = "markdown"
    JSON = "json"

class UserSearchInput(BaseModel):
    query: str = Field(..., description="Search query")
    response_format: ResponseFormat = Field(
        default=ResponseFormat.MARKDOWN,
        description="Output format: 'markdown' for human-readable or 'json' for machine-readable"
    )
```

**Markdown format**:
- Use headers, lists, and formatting for clarity
- Convert timestamps to human-readable format (e.g., "2024-01-15 10:30:00 UTC" instead of epoch)
- Show display names with IDs in parentheses (e.g., "@john.doe (U123456)")
- Omit verbose metadata (e.g., show only one profile image URL, not all sizes)
- Group related information logically

**JSON format**:
- Return complete, structured data suitable for programmatic processing
- Include all available fields and metadata
- Use consistent field names and types
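
These rules can live in one shared formatter. The following is a minimal sketch; `format_user` and the record fields (`name`, `id`, `updated`, `avatars`) are assumptions about a hypothetical API.

```python
import json
from datetime import datetime, timezone
from typing import Any, Dict

def format_user(user: Dict[str, Any], response_format: str = "markdown") -> str:
    '''Hypothetical formatter: compact Markdown or the complete record as JSON.'''
    if response_format == "json":
        return json.dumps(user, indent=2)  # Keep every field

    # Convert the epoch timestamp and leave out verbose fields such as avatars
    updated = datetime.fromtimestamp(user["updated"], tz=timezone.utc)
    return "\n".join([
        f"## @{user['name']} ({user['id']})",
        f"- **Updated**: {updated:%Y-%m-%d %H:%M:%S} UTC",
    ])

# Assumed record shape
user = {"name": "john.doe", "id": "U123456", "updated": 1705314600, "avatars": ["24.png", "512.png"]}
print(format_user(user))
# ## @john.doe (U123456)
# - **Updated**: 2024-01-15 10:30:00 UTC
```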

## Pagination Implementation

For tools that list resources:

```python
class ListInput(BaseModel):
    limit: Optional[int] = Field(default=20, description="Maximum results to return", ge=1, le=100)
    offset: Optional[int] = Field(default=0, description="Number of results to skip for pagination", ge=0)

async def list_items(params: ListInput) -> str:
    # Make API request with pagination
    data = await api_request(limit=params.limit, offset=params.offset)

    # Return pagination info
    response = {
        "total": data["total"],
        "count": len(data["items"]),
        "offset": params.offset,
        "items": data["items"],
        "has_more": data["total"] > params.offset + len(data["items"]),
        "next_offset": params.offset + len(data["items"]) if data["total"] > params.offset + len(data["items"]) else None
    }
    return json.dumps(response, indent=2)
```
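
On the calling side, `next_offset` is enough to walk every page. This sketch uses a hypothetical `fetch_all` loop and an in-memory `fake_page` stand-in for the real API.

```python
import asyncio
from typing import Any, Awaitable, Callable, Dict, List, Optional

PageFetcher = Callable[[int, int], Awaitable[Dict[str, Any]]]

async def fetch_all(fetch_page: PageFetcher, limit: int = 20) -> List[Any]:
    '''Hypothetical caller: follow next_offset until the last page.'''
    items: List[Any] = []
    offset: Optional[int] = 0
    while offset is not None:
        page = await fetch_page(limit, offset)
        if not page["items"]:
            break  # An empty page cannot advance the offset, so stop here
        items.extend(page["items"])
        offset = page["next_offset"]
    return items

async def fake_page(limit: int, offset: int) -> Dict[str, Any]:
    '''Stand-in for an API holding 45 items.'''
    data = list(range(45))
    chunk = data[offset:offset + limit]
    end = offset + len(chunk)
    return {"items": chunk, "next_offset": end if end < len(data) else None}

all_items = asyncio.run(fetch_all(fake_page))
print(len(all_items))  # 45
```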

## Error Handling

Provide clear, actionable error messages:

```python
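import httpx

def _handle_api_error(e: Exception) -> str:
    '''Consistent error formatting across all tools.'''
    if isinstance(e, httpx.HTTPStatusError):
        if e.response.status_code == 401:
            return "Error: Invalid API authentication. Please check your API key."
        elif e.response.status_code == 404: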
            return "Error: Resource not found. Please check the ID is correct."
        elif e.response.status_code == 403:
            return "Error: Permission denied. You don't have access to this resource."
        elif e.response.status_code == 429:
            return "Error: Rate limit exceeded. Please wait before making more requests."
        return f"Error: API request failed with status {e.response.status_code}"
    elif isinstance(e, httpx.TimeoutException):
        return "Error: Request timed out. Please try again."
    return f"Error: Unexpected error occurred: {type(e).__name__}"
```
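
Messages become more actionable when they name the next step. The helpers below are a hypothetical sketch; they assume the service sends a `Retry-After` header on 429 responses and that a lookup tool such as `example_search_users` exists.

```python
from typing import Optional

def not_found_message(resource: str, resource_id: str, lookup_tool: str) -> str:
    '''Hypothetical helper: point the agent at the tool that finds valid IDs.'''
    return f"Error: {resource} '{resource_id}' not found. Use {lookup_tool} to find a valid ID."

def rate_limit_message(retry_after: Optional[str]) -> str:
    '''Hypothetical helper: include the wait time when the header gives seconds.'''
    # Retry-After may also be an HTTP date, so only use purely numeric values
    if retry_after and retry_after.isdigit():
        return f"Error: Rate limit exceeded. Retry after {retry_after} seconds."
    return "Error: Rate limit exceeded. Please wait before making more requests."

print(rate_limit_message("30"))  # Error: Rate limit exceeded. Retry after 30 seconds.
```

With httpx, the header value can be read as `e.response.headers.get("Retry-After")`.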

## Shared Utilities

Extract common functionality into reusable functions:

```python
import httpx

API_BASE_URL = "https://api.example.com/v1"

# Shared API request function
async def _make_api_request(endpoint: str, method: str = "GET", **kwargs) -> dict:
    '''Reusable function for all API calls.'''
    async with httpx.AsyncClient() as client:
        response = await client.request(
            method,
            f"{API_BASE_URL}/{endpoint}",
            timeout=30.0,
            **kwargs
        )
        response.raise_for_status()
        return response.json()
```

## Async/Await Best Practices

Always use async/await for network requests and I/O operations:

```python
import httpx
import requests

API_URL = "https://api.example.com/v1"

# Good: Async network request
async def fetch_data(resource_id: str) -> dict:
    async with httpx.AsyncClient() as client:
        response = await client.get(f"{API_URL}/resource/{resource_id}")
        response.raise_for_status()
        return response.json()

# Bad: Synchronous request
def fetch_data(resource_id: str) -> dict:
    response = requests.get(f"{API_URL}/resource/{resource_id}")  # Blocks the event loop until the response arrives
    return response.json()
```
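
When a dependency only offers a blocking API, one option is to move the call to a worker thread. In this sketch, `blocking_lookup` is a hypothetical stand-in for a synchronous client.

```python
import asyncio
import time
from typing import Dict, List

def blocking_lookup(resource_id: str) -> Dict[str, str]:
    '''Hypothetical synchronous call; sleep simulates network latency.'''
    time.sleep(0.05)
    return {"id": resource_id}

async def fetch_many(resource_ids: List[str]) -> List[Dict[str, str]]:
    # to_thread keeps the event loop free; gather preserves input order
    return await asyncio.gather(
        *(asyncio.to_thread(blocking_lookup, rid) for rid in resource_ids)
    )

results = asyncio.run(fetch_many(["a", "b", "c"]))
print(results)  # [{'id': 'a'}, {'id': 'b'}, {'id': 'c'}]
```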

## Type Hints

Use type hints throughout:

```python
from typing import Optional, List, Dict, Any

async def get_user(user_id: str) -> Dict[str, Any]:
    data = await fetch_user(user_id)
    return {"id": data["id"], "name": data["name"]}
```

## Tool Docstrings

Every tool must have a comprehensive docstring with explicit type information:

```python
async def search_users(params: UserSearchInput) -> str:
    '''
    Search for users in the Example system by name, email, or team.

    This tool searches across all user profiles in the Example platform,
    supporting partial matches and various search filters. It does NOT
    create or modify users, only searches existing ones.

    Args:
        params (UserSearchInput): Validated input parameters containing:
            - query (str): Search string to match against names/emails (e.g., "john", "@example.com", "team:marketing")
            - limit (Optional[int]): Maximum results to return, between 1-100 (default: 20)
            - offset (Optional[int]): Number of results to skip for pagination (default: 0)

    Returns:
        str: JSON-formatted string containing search results with the following schema:

        Success response:
        {
            "total": int,           # Total number of matches found
            "count": int,           # Number of results in this response
            "offset": int,          # Current pagination offset
            "users": [
                {
                    "id": str,      # User ID (e.g., "U123456789")
                    "name": str,    # Full name (e.g., "John Doe")
                    "email": str,   # Email address (e.g., "john@example.com")
                    "team": str     # Team name (e.g., "Marketing") - optional
                }
            ]
        }

        Error response:
        "Error: <error message>" or "No users found matching '<query>'"

    Examples:
        - Use when: "Find all marketing team members" -> params with query="team:marketing"
        - Use when: "Search for John's account" -> params with query="john"
        - Don't use when: You need to create a user (use example_create_user instead)
        - Don't use when: You have a user ID and need full details (use example_get_user instead)

    Error Handling:
        - Input validation errors are handled by Pydantic model
        - Returns "Error: Rate limit exceeded" if too many requests (429 status)
        - Returns "Error: Invalid API authentication" if API key is invalid (401 status)
        - Returns formatted list of results or "No users found matching 'query'"
    '''
```

## Complete Example

The following server combines validation, shared utilities, error handling, and response formatting in one file:

```python
#!/usr/bin/env python3
'''
MCP Server for Example Service.

This server provides tools to interact with Example API, including user search,
project management, and data export capabilities.
'''

from typing import Optional, List, Dict, Any
from enum import Enum
import httpx
from pydantic import BaseModel, Field, field_validator, ConfigDict
from mcp.server.fastmcp import FastMCP

# Initialize the MCP server
mcp = FastMCP("example_mcp")

# Constants
API_BASE_URL = "https://api.example.com/v1"

# Enums
class ResponseFormat(str, Enum):
    '''Output format for tool responses.'''
    MARKDOWN = "markdown"
    JSON = "json"

# Pydantic Models for Input Validation
class UserSearchInput(BaseModel):
    '''Input model for user search operations.'''
    model_config = ConfigDict(
        str_strip_whitespace=True,
        validate_assignment=True
    )

    query: str = Field(..., description="Search string to match against names/emails", min_length=2, max_length=200)
    limit: Optional[int] = Field(default=20, description="Maximum results to return", ge=1, le=100)
    offset: Optional[int] = Field(default=0, description="Number of results to skip for pagination", ge=0)
    response_format: ResponseFormat = Field(default=ResponseFormat.MARKDOWN, description="Output format")

    # Runs after the Field constraints above; add custom query rules here
    @field_validator('query')
    @classmethod
    def validate_query(cls, v: str) -> str:
        if not v.strip():
            raise ValueError("Query cannot be empty or whitespace only")
        return v.strip()

# Shared utility functions
async def _make_api_request(endpoint: str, method: str = "GET", **kwargs) -> dict:
    '''Reusable function for all API calls.'''
    async with httpx.AsyncClient() as client:
        response = await client.request(
            method,
            f"{API_BASE_URL}/{endpoint}",
            timeout=30.0,
            **kwargs
        )
        response.raise_for_status()
        return response.json()

def _handle_api_error(e: Exception) -> str:
    '''Consistent error formatting across all tools.'''
    if isinstance(e, httpx.HTTPStatusError):
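        if e.response.status_code == 401:
            return "Error: Invalid API authentication. Please check your API key."
        elif e.response.status_code == 404: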
            return "Error: Resource not found. Please check the ID is correct."
        elif e.response.status_code == 403:
            return "Error: Permission denied. You don't have access to this resource."
        elif e.response.status_code == 429:
            return "Error: Rate limit exceeded. Please wait before making more requests."
        return f"Error: API request failed with status {e.response.status_code}"
    elif isinstance(e, httpx.TimeoutException):
        return "Error: Request timed out. Please try again."
    return f"Error: Unexpected error occurred: {type(e).__name__}"

# Tool definitions
@mcp.tool(
    name="example_search_users",
    annotations={
        "title": "Search Example Users",
        "readOnlyHint": True,
        "destructiveHint": False,
        "idempotentHint": True,
        "openWorldHint": True
    }
)
async def example_search_users(params: UserSearchInput) -> str:
    '''Search for users in the Example system by name, email, or team.

    [Full docstring as shown above]
    '''
    try:
        # Make API request using validated parameters
        data = await _make_api_request(
            "users/search",
            params={
                "q": params.query,
                "limit": params.limit,
                "offset": params.offset
            }
        )

        users = data.get("users", [])
        total = data.get("total", 0)

        if not users:
            return f"No users found matching '{params.query}'"

        # Format response based on requested format
        if params.response_format == ResponseFormat.MARKDOWN:
            lines = [f"# User Search Results: '{params.query}'", ""]
            lines.append(f"Found {total} users (showing {len(users)})")
            lines.append("")

            for user in users:
                lines.append(f"## {user['name']} ({user['id']})")
                lines.append(f"- **Email**: {user['email']}")
                if user.get('team'):
                    lines.append(f"- **Team**: {user['team']}")
                lines.append("")

            return "\n".join(lines)

        else:
            # Machine-readable JSON format
            import json
            response = {
                "total": total,
                "count": len(users),
                "offset": params.offset,
                "users": users
            }
            return json.dumps(response, indent=2)

    except Exception as e:
        return _handle_api_error(e)

if __name__ == "__main__":
    mcp.run()
```

---

## Advanced FastMCP Features

### Context Parameter Injection

FastMCP can automatically inject a `Context` parameter into tools for advanced capabilities like logging, progress reporting, resource reading, and user interaction:

```python
from mcp.server.fastmcp import FastMCP, Context

mcp = FastMCP("example_mcp")

@mcp.tool()
async def advanced_search(query: str, ctx: Context) -> str:
    '''Advanced tool with context access for logging and progress.'''

    # Report progress for long operations
    await ctx.report_progress(0.25, "Starting search...")

    # Log information for debugging
    await ctx.log_info("Processing query", {"query": query, "timestamp": datetime.now()})

    # Perform search
    results = await search_api(query)
    await ctx.report_progress(0.75, "Formatting results...")

    # Access server configuration
    server_name = ctx.fastmcp.name

    return format_results(results)

@mcp.tool()
async def interactive_tool(resource_id: str, ctx: Context) -> str:
    '''Tool that can request additional input from users.'''

    # Request sensitive information when needed
    api_key = await ctx.elicit(
        prompt="Please provide your API key:",
        input_type="password"
    )

    # Use the provided key
    return await api_call(resource_id, api_key)
```

**Context capabilities:**
- `ctx.report_progress(progress, message)` - Report progress for long operations
- `ctx.log_info(message, data)` / `ctx.log_error()` / `ctx.log_debug()` - Logging
- `ctx.elicit(prompt, input_type)` - Request input from users
- `ctx.fastmcp.name` - Access server configuration
- `ctx.read_resource(uri)` - Read MCP resources
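
Because tools receive the context as an ordinary argument, progress logic can be exercised without a running server. This sketch uses a hypothetical `RecordingContext` test double whose method accepts `progress` and `message`, like `ctx.report_progress(progress, message)` above.

```python
import asyncio
from typing import Any, List, Tuple

class RecordingContext:
    '''Hypothetical test double that records progress updates.'''
    def __init__(self) -> None:
        self.updates: List[Tuple[float, str]] = []

    # Mirrors ctx.report_progress(progress, message)
    async def report_progress(self, progress: float, message: str) -> None:
        self.updates.append((progress, message))

async def process_items(items: List[str], ctx: Any) -> int:
    '''Report one progress update per processed item.'''
    for index, item in enumerate(items, start=1):
        await asyncio.sleep(0)  # Placeholder for real async work
        await ctx.report_progress(index / len(items), f"Processed {item}")
    return len(items)

fake_ctx = RecordingContext()
count = asyncio.run(process_items(["a", "b"], fake_ctx))
print(fake_ctx.updates)  # [(0.5, 'Processed a'), (1.0, 'Processed b')]
```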

### Resource Registration

Expose data as resources for efficient, template-based access:

```python
@mcp.resource("file://documents/{name}")
async def get_document(name: str) -> str:
    '''Expose documents as MCP resources.

    Resources are useful for static or semi-static data that doesn't
    require complex parameters. They use URI templates for flexible access.
    '''
    document_path = f"./docs/{name}"
    with open(document_path, "r") as f:
        return f.read()

@mcp.resource("config://settings/{key}")
async def get_setting(key: str, ctx: Context) -> str:
    '''Expose configuration as resources with context.'''
    settings = await load_settings()
    return json.dumps(settings.get(key, {}))
```

**When to use Resources vs Tools:**
- **Resources**: For data access with simple parameters (URI templates)
- **Tools**: For complex operations with validation and business logic
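
To see why resource parameters stay simple, it helps to sketch how a URI template could map to function arguments. `match_uri` is a hypothetical illustration, not FastMCP's implementation, and it assumes each placeholder matches a single path segment.

```python
import re
from typing import Dict, Optional

def match_uri(template: str, uri: str) -> Optional[Dict[str, str]]:
    '''Hypothetical matcher: extract {placeholders} from a URI.'''
    # re.split puts literal text at even indexes and placeholder names at odd ones
    parts = re.split(r"\{(\w+)\}", template)
    pattern = "".join(
        f"(?P<{part}>[^/]+)" if index % 2 else re.escape(part)  # Assumption: no slashes in values
        for index, part in enumerate(parts)
    )
    match = re.fullmatch(pattern, uri)
    return match.groupdict() if match else None

print(match_uri("config://settings/{key}", "config://settings/theme"))  # {'key': 'theme'}
```

Every extracted value starts out as a plain string, so lookups that need filters, nested options, or side effects usually fit better as tools.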

### Structured Output Types

FastMCP supports multiple return types beyond strings:

```python
from typing import TypedDict
from dataclasses import dataclass
from pydantic import BaseModel

# TypedDict for structured returns
class UserData(TypedDict):
    id: str
    name: str
    email: str

@mcp.tool()
async def get_user_typed(user_id: str) -> UserData:
    '''Returns structured data - FastMCP handles serialization.'''
    return {"id": user_id, "name": "John Doe", "email": "john@example.com"}

# Pydantic models for complex validation
class DetailedUser(BaseModel):
    id: str
    name: str
    email: str
    created_at: datetime
    metadata: Dict[str, Any]

@mcp.tool()
async def get_user_detailed(user_id: str) -> DetailedUser:
    '''Returns Pydantic model - automatically generates schema.'''
    user = await fetch_user(user_id)
    return DetailedUser(**user)
```

### Lifespan Management

Initialize resources that persist across requests:

```python
from contextlib import asynccontextmanager

@asynccontextmanager
async def app_lifespan():
    '''Manage resources that live for the server's lifetime.'''
    # Initialize connections, load config, etc.
    db = await connect_to_database()
    config = load_configuration()

    # Make available to all tools
    yield {"db": db, "config": config}

    # Cleanup on shutdown
    await db.close()

mcp = FastMCP("example_mcp", lifespan=app_lifespan)

@mcp.tool()
async def query_data(query: str, ctx: Context) -> str:
    '''Access lifespan resources through context.'''
    db = ctx.request_context.lifespan_state["db"]
    results = await db.query(query)
    return format_results(results)
```
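
Yielding a dataclass instead of a dict gives tools attribute access and type checking. This minimal sketch uses a hypothetical `AppContext`, substitutes an in-memory SQLite database for a real connection, and drives the context manager directly instead of through a server.

```python
import asyncio
import sqlite3
from contextlib import asynccontextmanager
from dataclasses import dataclass
from typing import AsyncIterator

@dataclass
class AppContext:
    '''Hypothetical typed container for shared resources.'''
    db: sqlite3.Connection

@asynccontextmanager
async def typed_lifespan() -> AsyncIterator[AppContext]:
    db = sqlite3.connect(":memory:")  # Stand-in for a real database
    try:
        yield AppContext(db=db)
    finally:
        db.close()  # Runs on normal shutdown and on errors

async def demo() -> int:
    # No server is needed here
    async with typed_lifespan() as app:
        return app.db.execute("SELECT 1 + 1").fetchone()[0]

print(asyncio.run(demo()))  # 2
```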

### Transport Options

FastMCP supports two main transport mechanisms:

```python
# stdio transport (for local tools) - default
if __name__ == "__main__":
    mcp.run()

# Streamable HTTP transport (for remote servers)
if __name__ == "__main__":
    mcp.run(transport="streamable_http", port=8000)
```

**Transport selection:**
- **stdio**: Command-line tools, local integrations, subprocess execution
- **Streamable HTTP**: Web services, remote access, multiple clients
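
If one script needs to serve both cases, the transport can be chosen at startup. The `--transport` and `--port` flags below are hypothetical names defined by this sketch, not built-in SDK options.

```python
import argparse
from typing import List, Optional

def parse_args(argv: Optional[List[str]] = None) -> argparse.Namespace:
    '''Parse hypothetical startup flags for transport selection.'''
    parser = argparse.ArgumentParser(description="Example MCP server")
    parser.add_argument("--transport", choices=["stdio", "streamable_http"], default="stdio")
    parser.add_argument("--port", type=int, default=8000, help="Only relevant for HTTP")
    return parser.parse_args(argv)

args = parse_args(["--transport", "streamable_http", "--port", "9000"])
print(args.transport, args.port)  # streamable_http 9000
```

In a real entry point, call `parse_args()` with no arguments, then call `mcp.run()` for stdio or `mcp.run(transport=args.transport, port=args.port)` for HTTP.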

---

## Code Best Practices

### Code Composability and Reusability

Your implementation MUST prioritize composability and code reuse:

1. **Extract Common Functionality**:
   - Create reusable helper functions for operations used across multiple tools
   - Build shared API clients for HTTP requests instead of duplicating code
   - Centralize error handling logic in utility functions
   - Extract business logic into dedicated functions that can be composed
   - Extract shared markdown or JSON field selection & formatting functionality

2. **Avoid Duplication**:
   - NEVER copy-paste similar code between tools
   - If you find yourself writing similar logic twice, extract it into a function
   - Common operations like pagination, filtering, field selection, and formatting should be shared
   - Authentication/authorization logic should be centralized
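
As one example, the `try`/`except` block repeated in every tool can be factored into a decorator. `handle_errors` is a hypothetical sketch; it uses `functools.wraps` so the wrapped function keeps the name, docstring, and signature that schema generation relies on.

```python
import asyncio
import functools
from typing import Any, Awaitable, Callable

AsyncTool = Callable[..., Awaitable[str]]

def handle_errors(format_error: Callable[[Exception], str]) -> Callable[[AsyncTool], AsyncTool]:
    '''Hypothetical decorator: turn exceptions into formatted error strings.'''
    def decorator(func: AsyncTool) -> AsyncTool:
        @functools.wraps(func)  # Preserve metadata for introspection
        async def wrapper(*args: Any, **kwargs: Any) -> str:
            try:
                return await func(*args, **kwargs)
            except Exception as e:
                return format_error(e)
        return wrapper
    return decorator

@handle_errors(lambda e: f"Error: {type(e).__name__}")
async def example_get_item(item_id: str) -> str:
    '''Hypothetical tool that looks up an item by ID.'''
    return {"a1": "First item"}[item_id]

print(asyncio.run(example_get_item("missing")))  # Error: KeyError
```

Place it below `@mcp.tool(...)` so the registered function is the wrapped one, and pass a shared formatter such as `_handle_api_error`.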

### Python-Specific Best Practices

1. **Use Type Hints**: Always include type annotations for function parameters and return values
2. **Pydantic Models**: Define clear Pydantic models for all input validation
3. **Avoid Manual Validation**: Let Pydantic handle input validation with constraints
4. **Proper Imports**: Group imports (standard library, third-party, local)
5. **Error Handling**: Use specific exception types (httpx.HTTPStatusError, not generic Exception)
6. **Async Context Managers**: Use `async with` for resources that need cleanup
7. **Constants**: Define module-level constants in UPPER_CASE

## Quality Checklist

Before finalizing your Python MCP server implementation, ensure:

### Strategic Design
- [ ] Tools enable complete workflows, not just API endpoint wrappers
- [ ] Tool names reflect natural task subdivisions
- [ ] Response formats optimize for agent context efficiency
- [ ] Human-readable identifiers used where appropriate
- [ ] Error messages guide agents toward correct usage

### Implementation Quality
- [ ] FOCUSED IMPLEMENTATION: Most important and valuable tools implemented
- [ ] All tools have descriptive names and documentation
- [ ] Return types are consistent across similar operations
- [ ] Error handling is implemented for all external calls
- [ ] Server name follows format: `{service}_mcp`
- [ ] All network operations use async/await
- [ ] Common functionality is extracted into reusable functions
- [ ] Error messages are clear, actionable, and educational
- [ ] Outputs are properly validated and formatted

### Tool Configuration
- [ ] All tools set `name` and `annotations` in the decorator
- [ ] Annotations correctly set (readOnlyHint, destructiveHint, idempotentHint, openWorldHint)
- [ ] All tools use Pydantic BaseModel for input validation with Field() definitions
- [ ] All Pydantic Fields have explicit types and descriptions with constraints
- [ ] All tools have comprehensive docstrings with explicit input/output types
- [ ] Docstrings include complete schema structure for dict/JSON returns
- [ ] Pydantic models handle input validation (no manual validation needed)

### Advanced Features (where applicable)
- [ ] Context injection used for logging, progress, or elicitation
- [ ] Resources registered for appropriate data endpoints
- [ ] Lifespan management implemented for persistent connections
- [ ] Structured output types used (TypedDict, Pydantic models)
- [ ] Appropriate transport configured (stdio or streamable HTTP)

### Code Quality
- [ ] File imports everything it uses, including Pydantic
- [ ] Pagination is properly implemented where applicable
- [ ] Filtering options are provided for potentially large result sets
- [ ] All functions that use `await` are defined with `async def`
- [ ] HTTP client usage follows async patterns with proper context managers
- [ ] Type hints are used throughout the code
- [ ] Constants are defined at module level in UPPER_CASE

### Testing
- [ ] Server runs successfully: `python your_server.py --help`
- [ ] All imports resolve correctly
- [ ] Sample tool calls work as expected
- [ ] Error scenarios handled gracefully
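
A stdio server is expected to keep running while it waits for input, so a quick startup check can treat an early exit as a failure. `stays_running` is a hypothetical smoke test, sketched under the assumption that import or configuration errors surface within a few seconds.

```python
import subprocess
import sys
from typing import List

def stays_running(command: List[str], wait_seconds: float = 3.0) -> bool:
    '''Hypothetical smoke test: True if the process is still alive after the wait.'''
    # Keeping stdin open lets a stdio server wait for messages; stderr stays visible
    with subprocess.Popen(command, stdin=subprocess.PIPE, stdout=subprocess.DEVNULL) as proc:
        try:
            proc.wait(timeout=wait_seconds)
        except subprocess.TimeoutExpired:
            proc.kill()
            return True
        return False  # Exited early, likely a startup error

# Stand-in for a server: blocks reading stdin
print(stays_running([sys.executable, "-c", "import sys; sys.stdin.read()"], 1.0))  # True
```

For a real check, call `stays_running([sys.executable, "your_server.py"])`. This only confirms startup; it does not exercise any tools.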